# Discovery
Source: https://modelcontextprotocol.io/specification/2026-07-28/server/discover

`server/discover` lets a client query a server's supported protocol versions,
capabilities, and identity before sending any other requests. Servers **MUST**
implement it.

## Request

The request carries no parameters beyond the standard `_meta` field:

```json
{
  "jsonrpc": "2.0",
  "id": "discover-1",
  "method": "server/discover",
  "params": {
    "_meta": {
      "io.modelcontextprotocol/protocolVersion": "2026-07-28",
      "io.modelcontextprotocol/clientInfo": {
        "name": "ExampleClient",
        "version": "1.0.0"
      },
      "io.modelcontextprotocol/clientCapabilities": {}
    }
  }
}
```
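
The sketch below shows one way a client might assemble this request. The method
name and `_meta` keys come from the example above; the helper
`build_discover_request` and its parameters are hypothetical and are not part of
any SDK.

```python
import json
from typing import Any, Optional

META_PREFIX = "io.modelcontextprotocol/"


def build_discover_request(
    request_id: str,
    protocol_version: str,
    client_name: str,
    client_version: str,
    client_capabilities: Optional[dict[str, Any]] = None,
) -> dict[str, Any]:
    """Hypothetical helper: build a `server/discover` JSON-RPC request."""
    return {
        "jsonrpc": "2.0",
        "id": request_id,
        "method": "server/discover",
        # `_meta` is the only member of `params` for this method.
        "params": {
            "_meta": {
                META_PREFIX + "protocolVersion": protocol_version,
                META_PREFIX + "clientInfo": {
                    "name": client_name,
                    "version": client_version,
                },
                # An empty object is sent when no capabilities are given.
                META_PREFIX + "clientCapabilities": client_capabilities or {},
            }
        },
    }


# Reproduce the example request and serialize it.
request = build_discover_request("discover-1", "2026-07-28", "ExampleClient", "1.0.0")
print(json.dumps(request, indent=2))
```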

## Response

The server replies with its supported protocol versions, capabilities, and
identity. This operation supports [caching](/specification/2026-07-28/server/utilities/caching).

```json
{
  "jsonrpc": "2.0",
  "id": "discover-1",
  "result": {
    "resultType": "complete",
    "supportedVersions": ["2026-07-28"],
    "capabilities": {
      "tools": {},
      "resources": {}
    },
    "_meta": {
      "io.modelcontextprotocol/serverInfo": {
        "name": "ExampleServer",
        "version": "1.0.0"
      }
    },
    "instructions": "This server provides weather and resource utilities.",
    "ttlMs": 3600000,
    "cacheScope": "public"
  }
}
```
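
To illustrate how a client might reuse this result, here is a minimal sketch of
a time-to-live cache. It assumes that `ttlMs` is a freshness lifetime in
milliseconds and that a missing or non-positive value means "do not reuse"; the
caching page is authoritative on both points. `DiscoverCache`, `server_key`, and
`fetch` are hypothetical names.

```python
import time
from typing import Any, Callable

Result = dict[str, Any]


class DiscoverCache:
    """Hypothetical per-client cache for discovery results."""

    def __init__(self, clock: Callable[[], float] = time.monotonic) -> None:
        self._clock = clock  # returns seconds; injectable for testing
        self._entries: dict[str, tuple[float, Result]] = {}

    def get(self, server_key: str, fetch: Callable[[], Result]) -> Result:
        """Return a fresh cached result, or call `fetch` and store its result."""
        now = self._clock()
        entry = self._entries.get(server_key)
        if entry is not None and now < entry[0]:
            return entry[1]  # still within its lifetime

        result = fetch()  # hypothetical: sends server/discover, returns `result`
        received = self._clock()  # the lifetime starts when the response arrives
        # Assumption: `ttlMs` is a lifetime in milliseconds; absent means 0.
        ttl_ms = result.get("ttlMs", 0)
        if ttl_ms > 0:
            self._entries[server_key] = (received + ttl_ms / 1000, result)
        else:
            self._entries.pop(server_key, None)  # drop any expired entry
        return result
```

Under these assumptions, the example's `ttlMs` of `3600000` keeps the result for
one hour. The sketch ignores `cacheScope`, so it suits a single authorization
context; a cache shared across authorization contexts would need to consult that
field.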

## When to Call

Calling `server/discover` is optional for clients. A client may instead invoke
any RPC directly and handle
[`UnsupportedProtocolVersionError`](/specification/2026-07-28/schema#unsupportedprotocolversionerror)
if the server does not support the requested version. However, `server/discover`
is useful in two scenarios:

* **Presenting server information.** `server/discover` retrieves the server's
  identity, capabilities, and supported versions in a single request. For
  example, a client can present a server's capabilities from one
  `server/discover` response instead of probing with separate `tools/list`,
  `prompts/list`, and `resources/list` requests.
* **stdio backward-compatibility probe.** On stdio, there is no per-request
  HTTP status code to drive fallback. A client that supports both modern
  (per-request `_meta`) and legacy (`initialize` handshake) servers **SHOULD**
  send `server/discover` first; see
  [stdio: Backward Compatibility](/specification/2026-07-28/basic/transports/stdio#backward-compatibility)
  for the fallback rules.
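
The stdio probe can be sketched as follows. This is a simplification, not the
normative fallback rules: a result or a recognized modern JSON-RPC error signals
a modern server, and any other error or a timeout signals a legacy server.
`probe_server` and the `send` and `is_modern_error` callables are hypothetical.

```python
from typing import Any, Callable, Optional

Message = dict[str, Any]


def probe_server(
    send: Callable[[Message], Message],
    is_modern_error: Callable[[Message], bool],
    meta: Message,
) -> tuple[str, Optional[Message]]:
    """Hypothetical probe: classify a stdio server as "modern" or "legacy".

    `send` is assumed to write one request and return the matching response,
    or to raise `TimeoutError` if none arrives in time. `is_modern_error`
    recognizes modern errors such as `UnsupportedProtocolVersionError`.
    """
    try:
        response = send(
            {
                "jsonrpc": "2.0",
                "id": "discover-1",
                "method": "server/discover",
                "params": {"_meta": meta},
            }
        )
    except TimeoutError:
        # No response within a reasonable timeout: fall back to `initialize`.
        return "legacy", None

    if "result" in response:
        # The server implements discovery: continue with per-request `_meta`.
        return "modern", response["result"]

    error = response["error"]
    if is_modern_error(error):
        # Modern server: do not fall back to `initialize`. The caller picks a
        # version from the advertised `supported` list.
        return "modern", error

    # Any other error, whatever its code, means the server is legacy.
    return "legacy", None
```

Because stdio has no status line, the decision here rests on the body of the
JSON-RPC response, or on the lack of one.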

See [Protocol Version Negotiation](/specification/2026-07-28/basic/versioning#protocol-version-negotiation)
for the full version-selection flow. For HTTP-specific status codes returned for
unknown methods, see the [Protocol Version Header](/specification/2026-07-28/basic/transports/streamable-http#protocol-version-header)
section in Transports.
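
For contrast, a client that skips discovery might follow the sketch below: send
the RPC with its preferred version and retry once if the server rejects it. The
exception class is a hypothetical local stand-in, and the idea that the error
exposes a list of supported versions is an assumption; the schema defines the
actual error shape. `call_without_discovery` and `call` are also hypothetical.

```python
from typing import Any, Callable, Sequence


class UnsupportedProtocolVersionError(Exception):
    """Hypothetical stand-in for the protocol error of the same name."""

    def __init__(self, supported: Sequence[str]) -> None:
        super().__init__("unsupported protocol version")
        # Assumption: the error lists the versions the server accepts.
        self.supported = list(supported)


def call_without_discovery(
    call: Callable[[str, str], Any],
    method: str,
    client_versions: Sequence[str],
) -> Any:
    """Invoke `method` directly; `client_versions` is in preference order.

    `call(method, version)` is assumed to send the request and return its result.
    """
    try:
        return call(method, client_versions[0])
    except UnsupportedProtocolVersionError as err:
        # Retry with the next preferred version that the server accepts.
        for version in client_versions[1:]:
            if version in err.supported:
                return call(method, version)
        raise  # no common version: propagate the original error
```

This path saves a round trip when the first version is accepted and costs one
extra request when it is not.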

## Data Types

### DiscoverResult

A discovery result includes:

* `supportedVersions`: Protocol versions the server supports. The client should
  choose one of these for subsequent requests.
* `capabilities`: Capabilities the server supports (tools, resources, prompts,
  etc.).
* `_meta['io.modelcontextprotocol/serverInfo']`: Name and version of the server
  software. Servers **SHOULD** include this field.
* `instructions`: Optional natural-language guidance for LLMs on how to use
  this server effectively.
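
One plausible way to choose from `supportedVersions` is sketched below. It
assumes that version identifiers are `YYYY-MM-DD` strings (as in `2026-07-28`)
and that the client prefers the newest version both sides support; neither
policy is mandated by this section. `choose_version` is a hypothetical helper.

```python
from typing import Any, Iterable


def choose_version(result: dict[str, Any], client_versions: Iterable[str]) -> str:
    """Hypothetical helper: pick a version supported by client and server."""
    common = set(result["supportedVersions"]) & set(client_versions)
    if not common:
        raise ValueError("no mutually supported protocol version")
    # Assumption: YYYY-MM-DD identifiers, so string order equals date order.
    return max(common)


result = {"supportedVersions": ["2026-07-28"]}
print(choose_version(result, ["2026-07-28"]))  # prints 2026-07-28
```

The chosen value would then be sent as
`_meta['io.modelcontextprotocol/protocolVersion']` on subsequent requests.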

> [!NOTE]
>
> `serverInfo` is self-reported by the server and is not verified by the
> protocol. It is intended for display, logging, and debugging. Clients **SHOULD
> NOT** use it to change their behavior, and **SHOULD NOT** rely on it for
> security decisions.
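
The sketch below shows one way to respect this separation: `serverInfo` feeds
only a display label, while feature checks read `capabilities`. It assumes that
the presence of a key in `capabilities` indicates support, as in the response
example. `display_label`, `supports`, and the fallback text are hypothetical.

```python
from typing import Any

SERVER_INFO_KEY = "io.modelcontextprotocol/serverInfo"


def display_label(result: dict[str, Any]) -> str:
    """Hypothetical helper: text for UI and logs only, never for decisions."""
    info = result.get("_meta", {}).get(SERVER_INFO_KEY)
    if info is None:
        # The field is a SHOULD, so a server may omit it.
        return "(unnamed server)"
    return f"{info['name']} {info['version']}"


def supports(result: dict[str, Any], capability: str) -> bool:
    """Hypothetical helper: branch on capabilities, not on the server's name."""
    # Assumption: a present key (even with an empty object) means supported.
    return capability in result["capabilities"]


result = {
    "capabilities": {"tools": {}, "resources": {}},
    "_meta": {SERVER_INFO_KEY: {"name": "ExampleServer", "version": "1.0.0"}},
}
print(display_label(result))  # prints ExampleServer 1.0.0
print(supports(result, "prompts"))  # prints False
```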