# Overview
Source: https://modelcontextprotocol.io/specification/2026-07-28/server/index

Servers provide the fundamental building blocks for adding context to language models via
MCP. These three primitives shape how clients, servers, and language models interact:

* **Prompts**: Pre-defined templates or instructions that guide language model
  interactions
* **Resources**: Structured data or content that provides additional context to the model
* **Tools**: Executable functions that allow models to perform actions or retrieve
  information
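
To make the distinction concrete, the three primitives can be modeled as a template to
fill in, content to read, and a function to run. The following is a minimal in-memory
sketch: `ToyServer`, its method names, the URI, and the sample entries are hypothetical,
and the sketch does not reflect any MCP SDK or the protocol's message format.

```python
from dataclasses import dataclass, field
from typing import Any, Callable


@dataclass
class ToyServer:
    """Hypothetical container for the three primitives (not an SDK class)."""

    # Prompts: name -> template text with placeholders
    prompts: dict[str, str] = field(default_factory=dict)
    # Resources: URI -> content (assumed to be plain text here)
    resources: dict[str, str] = field(default_factory=dict)
    # Tools: name -> executable function
    tools: dict[str, Callable[..., Any]] = field(default_factory=dict)

    def get_prompt(self, name: str, arguments: dict[str, str]) -> str:
        # Fill the template's placeholders with the supplied arguments.
        return self.prompts[name].format(**arguments)

    def read_resource(self, uri: str) -> str:
        # Return the stored content unchanged.
        return self.resources[uri]

    def call_tool(self, name: str, arguments: dict[str, Any]) -> Any:
        # Run the registered function and return its result.
        return self.tools[name](**arguments)


# All names and values below are hypothetical sample data.
server = ToyServer(
    prompts={"summarize": "Summarize the notes about {topic}."},
    resources={"file:///notes.txt": "prompts resources tools"},
    tools={"count_words": lambda text: len(text.split())},
)

prompt = server.get_prompt("summarize", {"topic": "MCP"})
notes = server.read_resource("file:///notes.txt")
word_count = server.call_tool("count_words", {"text": notes})

print(prompt)      # Summarize the notes about MCP.
print(word_count)  # 3
```

In this sketch, only `call_tool` runs a registered function; prompts and resources return
text that is meant to become part of the model's context.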

The following control hierarchy summarizes which party controls each primitive:

| Primitive | Control | Description | Example |
| - | - | - | - |
| Prompts | User-controlled | Interactive templates invoked by user choice | Slash commands, menu options |
| Resources | Application-controlled | Contextual data attached and managed by the client | File contents, git history |
| Tools | Model-controlled | Functions exposed to the LLM to take actions | API POST requests, file writing |
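
One way a client might apply this hierarchy is to group what a server offers by the party
that controls it, for example showing prompts in a slash-command menu and passing tools to
the model. This is a sketch assuming a simplified `(primitive, name)` listing; the
`group_by_controller` helper and the sample names are hypothetical, not part of the
protocol.

```python
from enum import Enum


class Controller(Enum):
    USER = "user"
    APPLICATION = "application"
    MODEL = "model"


# The "Control" column of the table, expressed as a lookup.
CONTROLLED_BY = {
    "prompt": Controller.USER,
    "resource": Controller.APPLICATION,
    "tool": Controller.MODEL,
}


def group_by_controller(
    offerings: list[tuple[str, str]],
) -> dict[Controller, list[str]]:
    """Hypothetical helper: bucket (primitive, name) pairs by controlling party."""
    groups: dict[Controller, list[str]] = {c: [] for c in Controller}
    for primitive, name in offerings:
        # An unrecognized primitive raises KeyError instead of being misrouted.
        groups[CONTROLLED_BY[primitive]].append(name)
    return groups


# Hypothetical listing, loosely based on the table's examples.
groups = group_by_controller([
    ("prompt", "/review"),
    ("resource", "git history"),
    ("tool", "write_file"),
    ("resource", "file contents"),
])

print(groups[Controller.APPLICATION])  # ['git history', 'file contents']
```

Keeping the mapping in a single lookup makes it easy to check which party decides when
each kind of primitive is used.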

Each primitive is covered in more detail on its own page:

* [Prompts](/specification/2026-07-28/server/prompts)
* [Resources](/specification/2026-07-28/server/resources)
* [Tools](/specification/2026-07-28/server/tools)