# Prompts
Source: https://modelcontextprotocol.io/specification/2026-07-28/server/prompts

The Model Context Protocol (MCP) provides a standardized way for servers to expose prompt
templates to clients. Prompts allow servers to provide structured messages and
instructions for interacting with language models. Clients can discover available
prompts, retrieve their contents, and provide arguments to customize them.

> [!NOTE]
>
> For brevity, the request examples on this page omit the `_meta` request
> metadata (`io.modelcontextprotocol/protocolVersion`,
> `io.modelcontextprotocol/clientInfo`, and
> `io.modelcontextprotocol/clientCapabilities`). Every request **MUST** include
> the required `_meta` fields; see
> [`_meta`](/specification/2026-07-28/basic/index#_meta).

## User Interaction Model

Prompts are designed to be **user-controlled**: servers expose them to clients so that
the user can explicitly select them for use. "User-controlled" refers to who decides when
the prompt is used, not who authors its content. Prompt content is defined by the server.

Typically, prompts are triggered through user-initiated commands in the user interface,
which lets users discover and invoke the available prompts naturally.

For example, a client can expose prompts as slash commands:

![Example of prompt exposed as slash command](https://mintcdn.com/mcp/UAHvrCg8SwnAZwI3/specification/2026-07-28/server/slash-command.png?fit=max\&auto=format\&n=UAHvrCg8SwnAZwI3\&q=85\&s=7ed7762fc5e3b4b32cba2a71ede48000)

However, implementers are free to expose prompts through any interface pattern that suits
their needs; the protocol itself does not mandate any specific user interaction
model.
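
As one possible pattern, the sketch below maps prompt definitions to slash commands and
builds `prompts/get` parameters only when the user picks one. The helper names, the
`/name` syntax, the `summarize` prompt, and the fallback from `title` to `name` are
illustrative assumptions, not protocol requirements.

```python
def slash_commands(prompts):
    """Map hypothetical "/name" commands to the labels shown in a menu."""
    # Assumption: fall back to `name` when the optional `title` is absent.
    return {"/" + p["name"]: p.get("title", p["name"]) for p in prompts}


def on_user_command(command, arguments, prompts):
    """Build `prompts/get` params for a command the user explicitly selected."""
    if command not in slash_commands(prompts):
        raise ValueError(f"unknown command: {command}")
    return {"name": command[1:], "arguments": arguments}  # strip the leading "/"


prompts = [
    {"name": "code_review", "title": "Request Code Review"},
    {"name": "summarize"},  # hypothetical prompt without a title
]
menu = slash_commands(prompts)
params = on_user_command("/code_review", {"code": "x = 1"}, prompts)
print(menu)
print(params)
```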

## Capabilities

Servers that support prompts **MUST** declare the `prompts` capability in their
[`DiscoverResult`](/specification/2026-07-28/schema#discoverresult):

```json theme={null}
{
  "capabilities": {
    "prompts": {
      "listChanged": true
    }
  }
}
```

`listChanged` indicates whether the server will emit notifications when the list of
available prompts changes.
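
A client might read this declaration along the following lines. The function name is
hypothetical, and treating a missing `listChanged` as `false` is an assumption of this
sketch.

```python
def prompt_support(discover_result):
    """Return (supports_prompts, emits_list_changed) for a parsed DiscoverResult."""
    prompts = discover_result.get("capabilities", {}).get("prompts")
    # Compare with None: an empty object `{}` still declares the capability.
    if prompts is None:
        return False, False
    # Assumption: an absent `listChanged` means no notifications are sent.
    return True, bool(prompts.get("listChanged", False))


print(prompt_support({"capabilities": {"prompts": {"listChanged": True}}}))  # (True, True)
print(prompt_support({"capabilities": {"prompts": {}}}))  # (True, False)
print(prompt_support({"capabilities": {}}))  # (False, False)
```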

Servers that declare the `prompts` capability **MUST** respond to `prompts/list` requests
with the set of prompts currently available to the requesting client. This set **MAY** be
empty and **MAY** change over time (see
[List Changed Notification](#list-changed-notification)), but **MUST NOT** vary
per connection or as a side effect of other requests on the connection. Because
credentials are per-request input, not connection state, the set **MAY** vary by the
authorization presented on the request (for example, a server may return only the
prompts that the caller's granted scopes permit).
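
One way to satisfy both rules is to compute the list from the server's catalog and the
scopes on the current request alone. In this minimal sketch, the catalog layout, the
`deploy_checklist` prompt, the `ops:read` scope, and the function name are all
hypothetical.

```python
# Hypothetical catalog: (prompt definition, required scope or None if public).
CATALOG = [
    ({"name": "code_review"}, None),
    ({"name": "deploy_checklist"}, "ops:read"),
]


def visible_prompts(granted_scopes):
    """Return the prompts permitted by the scopes presented on this request."""
    # No connection object is consulted, so equal scopes yield equal lists.
    return [
        prompt
        for prompt, required_scope in CATALOG
        if required_scope is None or required_scope in granted_scopes
    ]


print([p["name"] for p in visible_prompts(set())])  # ['code_review']
print([p["name"] for p in visible_prompts({"ops:read"})])  # ['code_review', 'deploy_checklist']
```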

## Protocol Messages
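
Because the request examples on this page omit `_meta`, the sketch below shows one way a
client could attach it to every request. The helper name, the version string, the shape
and values of the client info, and the empty capability set are assumptions; the linked
`_meta` section is authoritative.

```python
import json

# Assumption: the specification revision date is used as the version string.
PROTOCOL_VERSION = "2026-07-28"


def build_request(request_id, method, params=None):
    """Return a JSON-RPC request whose params carry the `_meta` fields."""
    meta = {
        "io.modelcontextprotocol/protocolVersion": PROTOCOL_VERSION,
        # Assumption: placeholder client identity and no optional capabilities.
        "io.modelcontextprotocol/clientInfo": {"name": "example-client", "version": "0.1.0"},
        "io.modelcontextprotocol/clientCapabilities": {},
    }
    return {
        "jsonrpc": "2.0",
        "id": request_id,
        "method": method,
        # Copy the caller's params instead of mutating them.
        "params": {**(params or {}), "_meta": meta},
    }


request = build_request(1, "prompts/list", {"cursor": "optional-cursor-value"})
print(json.dumps(request, indent=2))
```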

### Listing Prompts

To retrieve available prompts, clients send a `prompts/list` request. This operation
supports [pagination](/specification/2026-07-28/server/utilities/pagination) and [caching](/specification/2026-07-28/server/utilities/caching).

**Request:**

```json theme={null}
{
  "jsonrpc": "2.0",
  "id": 1,
  "method": "prompts/list",
  "params": {
    "cursor": "optional-cursor-value"
  }
}
```

**Response:**

```json theme={null}
{
  "jsonrpc": "2.0",
  "id": 1,
  "result": {
    "resultType": "complete",
    "prompts": [
      {
        "name": "code_review",
        "title": "Request Code Review",
        "description": "Asks the LLM to analyze code quality and suggest improvements",
        "arguments": [
          {
            "name": "code",
            "description": "The code to review",
            "required": true
          }
        ],
        "icons": [
          {
            "src": "https://example.com/review-icon.svg",
            "mimeType": "image/svg+xml",
            "sizes": ["any"]
          }
        ]
      }
    ],
    "nextCursor": "next-page-cursor",
    "ttlMs": 600000,
    "cacheScope": "public"
  }
}
```
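
To collect the full list, a client can pass each `nextCursor` back as `cursor` until the
server stops returning one. This sketch assumes a hypothetical `send(method, params)`
transport that returns the `result` object; the in-memory pages stand in for a real
server.

```python
def list_all_prompts(send):
    """Follow `nextCursor` until the last page and return every prompt."""
    prompts, cursor = [], None
    while True:
        # The first request carries no cursor; later ones echo it back unchanged.
        params = {} if cursor is None else {"cursor": cursor}
        result = send("prompts/list", params)
        prompts.extend(result["prompts"])
        cursor = result.get("nextCursor")
        if cursor is None:  # no cursor means this was the last page
            return prompts


# Hypothetical two-page server, keyed by cursor.
PAGES = {
    None: {"prompts": [{"name": "code_review"}], "nextCursor": "next-page-cursor"},
    "next-page-cursor": {"prompts": [{"name": "summarize"}]},
}


def fake_send(method, params):
    """Stand-in transport that looks up the page for the requested cursor."""
    return PAGES[params.get("cursor")]


names = [p["name"] for p in list_all_prompts(fake_send)]
print(names)  # ['code_review', 'summarize']
```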

### Getting a Prompt

To retrieve a specific prompt, clients send a `prompts/get` request. Arguments may be
auto-completed through [the completion API](/specification/2026-07-28/server/utilities/completion).

**Request:**

```json theme={null}
{
  "jsonrpc": "2.0",
  "id": 2,
  "method": "prompts/get",
  "params": {
    "name": "code_review",
    "arguments": {
      "code": "def hello():\n    print('world')"
    }
  }
}
```

**Response:**

```json theme={null}
{
  "jsonrpc": "2.0",
  "id": 2,
  "result": {
    "resultType": "complete",
    "description": "Code review prompt",
    "messages": [
      {
        "role": "user",
        "content": {
          "type": "text",
          "text": "Please review this Python code:\ndef hello():\n    print('world')"
        }
      }
    ]
  }
}
```
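
On the server side, resolving a prompt amounts to substituting the supplied arguments into
a message template. The sketch below produces the result shown above; the renderer
registry and function names are hypothetical, and error handling is left out.

```python
def render_code_review(arguments):
    """Build the `prompts/get` result for the `code_review` prompt."""
    text = "Please review this Python code:\n" + arguments["code"]
    return {
        "resultType": "complete",
        "description": "Code review prompt",
        "messages": [{"role": "user", "content": {"type": "text", "text": text}}],
    }


# Hypothetical registry mapping prompt names to render functions.
RENDERERS = {"code_review": render_code_review}


def get_prompt(params):
    """Dispatch `prompts/get` params to the matching renderer."""
    return RENDERERS[params["name"]](params.get("arguments", {}))


result = get_prompt(
    {"name": "code_review", "arguments": {"code": "def hello():\n    print('world')"}}
)
print(result["messages"][0]["content"]["text"])
```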

Servers **MAY** also respond to `prompts/get` with an [`InputRequiredResult`](/specification/2026-07-28/basic/patterns/mrtr#inputrequiredresult) to indicate that additional input is needed before the prompt can be resolved. This follows the [multi round-trip requests](/specification/2026-07-28/basic/patterns/mrtr#multi-round-trip-requests) mechanism. When retrying the request, clients include `inputResponses` and, if provided by the server, `requestState` in the request parameters.
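
The retry parameters could be assembled roughly as follows. The function name, the `requestState` value, and the contents of `inputResponses` are placeholders; the linked multi round-trip page defines their actual shapes.

```python
def retry_params(original_params, input_required, input_responses):
    """Build params for retrying `prompts/get` after an InputRequiredResult."""
    params = {**original_params, "inputResponses": input_responses}
    # Echo `requestState` back only when the server provided it.
    if "requestState" in input_required:
        params["requestState"] = input_required["requestState"]
    return params


original = {"name": "code_review", "arguments": {"code": "x = 1"}}
responses = {"example-input": {}}  # placeholder: real shape is defined by the MRTR page

with_state = retry_params(original, {"requestState": "opaque-state"}, responses)
without_state = retry_params(original, {}, responses)
print(sorted(with_state))  # ['arguments', 'inputResponses', 'name', 'requestState']
print(sorted(without_state))  # ['arguments', 'inputResponses', 'name']
```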

### List Changed Notification

When the list of available prompts changes, servers that declared the `listChanged`
capability **SHOULD** send a notification to clients that have opened a
[`subscriptions/listen`](/specification/2026-07-28/basic/patterns/subscriptions) stream with
`promptsListChanged: true`:

```json theme={null}
{
  "jsonrpc": "2.0",
  "method": "notifications/prompts/list_changed",
  "params": {
    "_meta": {
      "io.modelcontextprotocol/subscriptionId": "listen-1"
    }
  }
}
```
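
A client that caches the prompt list can treat this notification as a signal to discard
its copy. The class below is a minimal sketch: its name and `fetch` callback are
hypothetical, it handles a single page, and it uses `ttlMs` as a freshness lifetime in
milliseconds.

```python
import time


class PromptCache:
    """Hypothetical client-side cache for a single-page `prompts/list` result."""

    def __init__(self, fetch, clock=time.monotonic):
        self._fetch = fetch  # callable returning a `prompts/list` result
        self._clock = clock
        self._prompts = None
        self._expires_at = 0.0

    def get(self):
        """Return cached prompts, refetching when missing or expired."""
        if self._prompts is None or self._clock() >= self._expires_at:
            result = self._fetch()
            self._prompts = result["prompts"]
            # `ttlMs` is a lifetime in milliseconds.
            self._expires_at = self._clock() + result["ttlMs"] / 1000
        return self._prompts

    def on_notification(self, message):
        """Drop the cached list when the server reports a change."""
        if message.get("method") == "notifications/prompts/list_changed":
            self._prompts = None


calls = []


def fake_fetch():
    """Stand-in for a `prompts/list` round trip that records each call."""
    calls.append("prompts/list")
    return {"prompts": [{"name": "code_review"}], "ttlMs": 600000}


cache = PromptCache(fake_fetch)
cache.get()  # first call fetches
cache.get()  # served from the cache
cache.on_notification({"method": "notifications/prompts/list_changed"})
cache.get()  # fetches again after invalidation
print(len(calls))  # 2
```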

## Message Flow

```mermaid theme={null}
sequenceDiagram
    participant Client
    participant Server

    Note over Client,Server: Discovery
    Client->>Server: prompts/list
    Server-->>Client: List of prompts

    Note over Client,Server: Usage
    Client->>Server: prompts/get
    Server-->>Client: Prompt content

    opt listChanged
      Client->>Server: subscriptions/listen (promptsListChanged: true)
      Server--)Client: notifications/subscriptions/acknowledged
      Note over Client,Server: Changes
      Server--)Client: notifications/prompts/list_changed
      Client->>Server: prompts/list
      Server-->>Client: Updated prompts
    end
```

## Data Types

### Prompt

A prompt definition includes:

* `name`: Unique identifier for the prompt
* `title`: Optional human-readable name of the prompt for display purposes
* `description`: Optional human-readable description
* `icons`: Optional array of icons for display in user interfaces
* `arguments`: Optional list of arguments for customization
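
These fields can be modeled as a record with one required member. The class below is an
illustrative sketch rather than an SDK type, and it assumes unset optional fields are
omitted from the JSON instead of being sent as `null`.

```python
from dataclasses import asdict, dataclass
from typing import Optional


@dataclass
class Prompt:
    """Hypothetical in-memory form of a prompt definition."""

    name: str
    title: Optional[str] = None
    description: Optional[str] = None
    icons: Optional[list] = None
    arguments: Optional[list] = None

    def to_json(self):
        # Assumption: leave unset optional fields out of the serialized object.
        return {key: value for key, value in asdict(self).items() if value is not None}


prompt = Prompt(name="code_review", title="Request Code Review")
print(prompt.to_json())  # {'name': 'code_review', 'title': 'Request Code Review'}
```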

### PromptMessage

Messages in a prompt can contain:

* `role`: Either "user" or "assistant" to indicate the speaker
* `content`: One of the following content types:

> [!NOTE]
>
> All content types in prompt messages support optional
> [annotations](/specification/2026-07-28/server/resources#annotations) for
> metadata about audience, priority, and modification times.

#### Text Content

Text content represents plain text messages:

```json theme={null}
{
  "type": "text",
  "text": "The text content of the message"
}
```

This is the most common content type used for natural language interactions.

#### Image Content

Image content carries visual information in messages:

```json theme={null}
{
  "type": "image",
  "data": "base64-encoded-image-data",
  "mimeType": "image/png"
}
```

The image data **MUST** be base64-encoded and accompanied by a valid MIME type. This
enables multi-modal interactions where visual context is important.

#### Audio Content

Audio content carries audio data in messages:

```json theme={null}
{
  "type": "audio",
  "data": "base64-encoded-audio-data",
  "mimeType": "audio/wav"
}
```

The audio data **MUST** be base64-encoded and accompanied by a valid MIME type. This
enables multi-modal interactions where audio context is important.
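
Image and audio content share the same shape, so one helper can build both. In this
sketch the function name is hypothetical, and the MIME check (the type prefix must match
the content type) is a simplification rather than full validation.

```python
import base64
import io
import wave


def media_content(kind, raw, mime_type):
    """Build an `image` or `audio` content object from raw bytes."""
    # Assumption: a simple prefix check stands in for full MIME validation.
    if kind not in ("image", "audio") or not mime_type.startswith(kind + "/"):
        raise ValueError(f"{mime_type!r} is not a valid MIME type for {kind!r} content")
    return {
        "type": kind,
        "data": base64.b64encode(raw).decode("ascii"),  # JSON needs text, not bytes
        "mimeType": mime_type,
    }


# Generate 0.1 seconds of 16-bit mono silence as a WAV file in memory.
buffer = io.BytesIO()
with wave.open(buffer, "wb") as wav:
    wav.setnchannels(1)
    wav.setsampwidth(2)
    wav.setframerate(8000)
    wav.writeframes(b"\x00\x00" * 800)

audio = media_content("audio", buffer.getvalue(), "audio/wav")
print(audio["type"], audio["mimeType"])  # audio audio/wav
```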

#### Resource Links

Prompt messages **MAY** include links to
[Resources](/specification/2026-07-28/server/resources) to provide additional context or
data without embedding the resource contents directly. In this case, the prompt message
contains a URI that the client can fetch:

```json theme={null}
{
  "type": "resource_link",
  "uri": "file:///project/src/main.rs",
  "name": "main.rs",
  "description": "Primary application entry point",
  "mimeType": "text/x-rust"
}
```

Resource links support the same [Resource annotations](/specification/2026-07-28/server/resources#annotations)
as regular resources to help clients understand how to use them.
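
A server could derive such a link from a file path as sketched below. The helper name is
hypothetical, and the sketch assumes absolute POSIX paths exposed through `file://` URIs.

```python
from pathlib import PurePosixPath
from urllib.parse import quote


def file_resource_link(path, description, mime_type):
    """Build a `resource_link` content object without reading the file."""
    posix_path = PurePosixPath(path)
    if not posix_path.is_absolute():
        raise ValueError("expected an absolute POSIX path")
    return {
        "type": "resource_link",
        # quote() percent-encodes characters such as spaces but keeps "/" intact.
        "uri": "file://" + quote(str(posix_path)),
        "name": posix_path.name,
        "description": description,
        "mimeType": mime_type,
    }


link = file_resource_link(
    "/project/src/main.rs", "Primary application entry point", "text/x-rust"
)
print(link["uri"])  # file:///project/src/main.rs
```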

#### Embedded Resources

Embedded resources place the contents of server-side resources directly in messages:

```json theme={null}
{
  "type": "resource",
  "resource": {
    "uri": "resource://example",
    "mimeType": "text/plain",
    "text": "Resource content"
  }
}
```

Embedded resources can contain either text or binary (blob) data and **MUST** include:

* A valid resource URI
* The appropriate MIME type
* Either text content or base64-encoded blob data

Embedded resources let prompts incorporate server-managed content, such as documentation,
code samples, or other reference materials, directly into the conversation.
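
The choice between text and binary data might be handled as in the sketch below. The
function name is hypothetical, and selecting the variant from the Python type (`str` for
`text`, `bytes` for `blob`) is a convention assumed for this example.

```python
import base64


def embedded_resource(uri, mime_type, content):
    """Build a `resource` content object holding either text or blob data."""
    resource = {"uri": uri, "mimeType": mime_type}
    if isinstance(content, bytes):
        # Binary data is base64-encoded into the `blob` field.
        resource["blob"] = base64.b64encode(content).decode("ascii")
    else:
        resource["text"] = content
    return {"type": "resource", "resource": resource}


text_item = embedded_resource("resource://example", "text/plain", "Resource content")
# Hypothetical URI for a binary resource.
blob_item = embedded_resource("resource://data", "application/octet-stream", b"\x00\x01\x02")
print(blob_item["resource"]["blob"])  # AAEC
```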

## Error Handling

Servers **SHOULD** return standard JSON-RPC errors for common failure cases:

* Invalid prompt name: `-32602` (Invalid params)
* Missing required arguments: `-32602` (Invalid params)
* Internal errors: `-32603` (Internal error)
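
The three cases above could map onto a `prompts/get` handler roughly as follows. The
registry layout, the `greet` and `broken` prompts, the function names, and the error
message wording are assumptions for illustration.

```python
INVALID_PARAMS = -32602
INTERNAL_ERROR = -32603


def error_response(request_id, code, message):
    """Build a standard JSON-RPC error response."""
    return {"jsonrpc": "2.0", "id": request_id, "error": {"code": code, "message": message}}


def handle_get(request, registry):
    """Validate a `prompts/get` request, then render it or return an error."""
    params = request.get("params", {})
    entry = registry.get(params.get("name"))
    if entry is None:
        return error_response(request["id"], INVALID_PARAMS, "Unknown prompt name")
    arguments = params.get("arguments", {})
    missing = [name for name in entry["required"] if name not in arguments]
    if missing:
        message = "Missing required arguments: " + ", ".join(missing)
        return error_response(request["id"], INVALID_PARAMS, message)
    try:
        messages = entry["render"](arguments)
    except Exception:
        # Report a generic message so internal details do not leak to the client.
        return error_response(request["id"], INTERNAL_ERROR, "Internal error")
    result = {"resultType": "complete", "messages": messages}
    return {"jsonrpc": "2.0", "id": request["id"], "result": result}


def render_greet(arguments):
    text = "Hello, " + arguments["who"]
    return [{"role": "user", "content": {"type": "text", "text": text}}]


def render_broken(arguments):
    raise RuntimeError("simulated failure")


# Hypothetical registry: required argument names plus a render function.
REGISTRY = {
    "greet": {"required": ["who"], "render": render_greet},
    "broken": {"required": [], "render": render_broken},
}

for name in ("unknown", "greet", "broken"):
    response = handle_get({"id": 1, "params": {"name": name}}, REGISTRY)
    print(name, response["error"]["code"])
```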

## Implementation Considerations

1. Servers **SHOULD** validate prompt arguments before processing
2. Clients **SHOULD** handle pagination for large prompt lists
3. Both parties **SHOULD** respect capability negotiation

## Security

Implementations **MUST** carefully validate all prompt inputs and outputs to prevent
injection attacks and unauthorized access to resources.
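
As one narrow example, a prompt that embeds a file named by a client-supplied argument
could confine that argument to an allowed directory. The directory and function name are
hypothetical, and this check covers path traversal only, not injection in general.

```python
from pathlib import Path

# Hypothetical directory holding the files that prompts may embed.
ALLOWED_ROOT = Path("/srv/prompt-resources")


def resolve_resource_path(requested, root=ALLOWED_ROOT):
    """Resolve a client-supplied path, rejecting anything outside `root`."""
    resolved_root = root.resolve()
    # resolve() collapses ".." segments and follows symlinks before the check.
    candidate = (resolved_root / requested).resolve()
    if resolved_root not in candidate.parents:
        raise PermissionError(f"path is outside the allowed directory: {requested!r}")
    return candidate


print(resolve_resource_path("docs/style-guide.md"))
try:
    resolve_resource_path("../../etc/passwd")
except PermissionError as error:
    print("rejected:", error)
```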