# Resources
Source: https://modelcontextprotocol.io/specification/2026-07-28/server/resources

The Model Context Protocol (MCP) provides a standardized way for servers to expose
resources to clients. Resources allow servers to share data that provides context to
language models, such as files, database schemas, or application-specific information.
Each resource is uniquely identified by a
[URI](https://datatracker.ietf.org/doc/html/rfc3986).

> [!NOTE]
>
> For brevity, the request examples on this page omit the `_meta` request
> metadata (`io.modelcontextprotocol/protocolVersion`,
> `io.modelcontextprotocol/clientInfo`, and
> `io.modelcontextprotocol/clientCapabilities`). Every request **MUST** include
> the required `_meta` fields; see
> [`_meta`](/specification/2026-07-28/basic/index#_meta).

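As a non-normative sketch, a client could attach the omitted metadata in one place so that
no request is sent without it. The `build_request` helper and the values shown are
hypothetical, and placing `_meta` inside `params` is an assumption based on the
notification examples on this page.

```python
from typing import Optional

# Assumption: the value shapes are illustrative; the `_meta` reference is authoritative.
REQUEST_META = {
    "io.modelcontextprotocol/protocolVersion": "2026-07-28",
    "io.modelcontextprotocol/clientInfo": {"name": "example-client", "version": "0.1.0"},
    "io.modelcontextprotocol/clientCapabilities": {},
}


def build_request(request_id: int, method: str, params: Optional[dict] = None) -> dict:
    """Hypothetical helper: wrap params in a JSON-RPC request that carries `_meta`."""
    return {
        "jsonrpc": "2.0",
        "id": request_id,
        "method": method,
        # Assumption: `_meta` sits inside `params`, next to the method's own fields.
        "params": {**(params or {}), "_meta": dict(REQUEST_META)},
    }


request = build_request(2, "resources/read", {"uri": "file:///project/src/main.rs"})
```
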
## User Interaction Model

Resources in MCP are designed to be **application-driven**, with host applications
determining how to incorporate context based on their needs.

For example, applications could:

* Expose resources through UI elements for explicit selection, in a tree or list view
* Allow the user to search through and filter available resources
* Implement automatic context inclusion, based on heuristics or the AI model's selection

![Example of resource context picker](https://mintcdn.com/mcp/UAHvrCg8SwnAZwI3/specification/2026-07-28/server/resource-picker.png?fit=max\&auto=format\&n=UAHvrCg8SwnAZwI3\&q=85\&s=e2aa63c0e97d97eff5da87bdd3c2260e)

These patterns are only examples. The protocol does not mandate a specific user
interaction model, and implementations are free to expose resources through any
interface pattern that suits their needs.

## Capabilities

Servers that support resources **MUST** declare the `resources` capability:

```json theme={null}
{
  "capabilities": {
    "resources": {
      "listChanged": true,
      "subscribe": true
    }
  }
}
```

The capability supports two optional features:

* `listChanged`: whether the server will emit notifications when the list of available
  resources changes.
* `subscribe`: whether the server supports resource-specific update notifications
  for resources requested through `subscriptions/listen` using the
  `resourceSubscriptions` filter.

Servers may advertise either feature, both, or neither.

Servers that support neither `listChanged` nor `subscribe` may omit both fields:

```json theme={null}
{
  "capabilities": {
    "resources": {}
  }
}
```
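
A client therefore has to distinguish a missing `resources` key (no resource support)
from an empty object (resource support without the optional features). A minimal sketch,
assuming an omitted field means the feature is unsupported; `resource_features` is a
hypothetical helper name.

```python
from typing import Optional


def resource_features(capabilities: dict) -> Optional[dict]:
    """Hypothetical helper: return feature flags, or None if resources are unsupported."""
    resources = capabilities.get("resources")
    # Compare against None: an empty dict is falsy but still declares the capability.
    if resources is None:
        return None
    # Assumption: an omitted field is treated as false.
    return {
        "listChanged": bool(resources.get("listChanged", False)),
        "subscribe": bool(resources.get("subscribe", False)),
    }
```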

Servers that declare the `resources` capability **MUST** respond to `resources/list`
requests with the set of resources currently available to the requesting client. This set
**MAY** be empty and **MAY** change over time (see
[List Changed Notification](#list-changed-notification)), but **MUST NOT** vary
per-connection or as a side effect of other requests on the connection. The set
**MAY** vary by the authorization presented on the request (for example, returning
only the resources the caller's granted scopes permit), since credentials are
per-request input, not connection state.
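
One way to satisfy these rules is to compute the list only from the current catalog and
the request's credentials. In this sketch the catalog, the `secrets:read` scope name, and
`list_resources` are hypothetical.

```python
# Hypothetical catalog: each resource is paired with the scope it requires (None = none).
CATALOG = [
    ({"uri": "file:///project/README.md", "name": "README.md"}, None),
    ({"uri": "file:///project/secrets.env", "name": "secrets.env"}, "secrets:read"),
]


def list_resources(granted_scopes: set) -> list:
    """Return the resources visible to a caller holding the given scopes."""
    # No connection or session state is read or written, so the same scopes
    # and the same catalog always produce the same list.
    return [
        resource
        for resource, required in CATALOG
        if required is None or required in granted_scopes
    ]
```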

## Protocol Messages

### Listing Resources

To discover available resources, clients send a `resources/list` request. This operation
supports [pagination](/specification/2026-07-28/server/utilities/pagination) and [caching](/specification/2026-07-28/server/utilities/caching).

**Request:**

```json theme={null}
{
  "jsonrpc": "2.0",
  "id": 1,
  "method": "resources/list",
  "params": {
    "cursor": "optional-cursor-value"
  }
}
```

**Response:**

```json theme={null}
{
  "jsonrpc": "2.0",
  "id": 1,
  "result": {
    "resultType": "complete",
    "resources": [
      {
        "uri": "file:///project/src/main.rs",
        "name": "main.rs",
        "title": "Rust Software Application Main File",
        "description": "Primary application entry point",
        "mimeType": "text/x-rust",
        "icons": [
          {
            "src": "https://example.com/rust-file-icon.png",
            "mimeType": "image/png",
            "sizes": ["48x48"]
          }
        ]
      }
    ],
    "nextCursor": "next-page-cursor",
    "ttlMs": 300000,
    "cacheScope": "public"
  }
}
```
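
To collect the full list, a client can pass each `nextCursor` back as `cursor`. A minimal
sketch, assuming an absent `nextCursor` marks the last page; `send` stands in for the
transport and the two pages are hypothetical test data.

```python
from typing import Callable


def list_all_resources(send: Callable[[str, dict], dict]) -> list:
    """Follow cursors until the server stops returning `nextCursor`."""
    resources = []
    cursor = None
    while True:
        params = {} if cursor is None else {"cursor": cursor}
        result = send("resources/list", params)
        resources.extend(result["resources"])
        # The cursor is echoed back unchanged; the client does not parse it.
        cursor = result.get("nextCursor")
        if cursor is None:  # Assumption: no cursor means this was the last page.
            return resources


# Hypothetical in-memory server with two pages, keyed by cursor.
PAGES = {
    None: {"resources": [{"uri": "file:///a.txt", "name": "a.txt"}], "nextCursor": "p2"},
    "p2": {"resources": [{"uri": "file:///b.txt", "name": "b.txt"}]},
}
everything = list_all_resources(lambda method, params: PAGES[params.get("cursor")])
```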

### Reading Resources

To retrieve resource contents, clients send a `resources/read` request. This operation
supports [caching](/specification/2026-07-28/server/utilities/caching).

**Request:**

```json theme={null}
{
  "jsonrpc": "2.0",
  "id": 2,
  "method": "resources/read",
  "params": {
    "uri": "file:///project/src/main.rs"
  }
}
```

**Response:**

```json theme={null}
{
  "jsonrpc": "2.0",
  "id": 2,
  "result": {
    "resultType": "complete",
    "contents": [
      {
        "uri": "file:///project/src/main.rs",
        "mimeType": "text/x-rust",
        "text": "fn main() {\n    println!(\"Hello world!\");\n}"
      }
    ],
    "ttlMs": 60000,
    "cacheScope": "private"
  }
}
```
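
The `ttlMs` field can drive a simple client-side cache. This sketch assumes `ttlMs` is a
freshness lifetime in milliseconds counted from receipt; the caching page is authoritative
for the exact semantics. `ReadCache` is a hypothetical class.

```python
import time
from typing import Callable, Optional


class ReadCache:
    """Hypothetical cache of `resources/read` results, keyed by URI."""

    def __init__(self, clock: Callable[[], float] = time.monotonic):
        self._clock = clock  # Returns seconds; injectable for testing.
        self._entries = {}

    def put(self, uri: str, result: dict) -> None:
        ttl_ms = result.get("ttlMs", 0)
        if ttl_ms > 0:
            # Assumption: the lifetime starts when the result is received.
            self._entries[uri] = (self._clock() + ttl_ms / 1000, result)
        else:
            self._entries.pop(uri, None)  # Drop any older entry for this URI.

    def get(self, uri: str) -> Optional[dict]:
        entry = self._entries.get(uri)
        if entry is None:
            return None
        expires_at, result = entry
        if self._clock() >= expires_at:
            del self._entries[uri]
            return None
        return result
```

The sketch ignores `cacheScope`. Keeping one cache instance per set of credentials is a
conservative way to avoid sharing `"private"` results between callers.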

Servers **MAY** return multiple resource contents in response to a single
`resources/read` request. For example, a server could return the contents of
several files when a directory resource is read.
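
A sketch of the directory case, assuming a hypothetical in-memory store in which a
directory exists only if it contains at least one file. `FILES` and `read_directory` are
illustrative names, and the caching values are copied from the example response above.

```python
# Hypothetical store: URI -> (MIME type, text).
FILES = {
    "file:///project/src/main.rs": ("text/x-rust", "fn main() {}"),
    "file:///project/src/lib.rs": ("text/x-rust", "pub fn run() {}"),
    "file:///project/README.md": ("text/markdown", "# Project"),
}


def read_directory(directory_uri: str) -> dict:
    """Return one `contents` entry per file under the directory, at any depth."""
    prefix = directory_uri.rstrip("/") + "/"
    contents = [
        {"uri": uri, "mimeType": mime_type, "text": text}
        for uri, (mime_type, text) in sorted(FILES.items())
        if uri.startswith(prefix)
    ]
    if not contents:
        # The caller maps this to a JSON-RPC error instead of an empty array.
        raise LookupError(directory_uri)
    return {
        "resultType": "complete",
        "contents": contents,
        "ttlMs": 60000,
        "cacheScope": "private",
    }
```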

Servers **MAY** also respond to `resources/read` with an [`InputRequiredResult`](/specification/2026-07-28/basic/patterns/mrtr#inputrequiredresult) to indicate that additional input is needed before the resource can be read. This follows the [multi round-trip requests](/specification/2026-07-28/basic/patterns/mrtr#multi-round-trip-requests) mechanism. When retrying the request, clients include `inputResponses` and, if provided by the server, `requestState` in the request parameters.
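
The retry parameters can be assembled as in this sketch. It assumes `requestState` is a top-level field of the `InputRequiredResult`; `build_retry_params` and the sample values are hypothetical, and the real shape of `inputResponses` is defined by the multi round-trip requests page.

```python
def build_retry_params(original_params: dict, result: dict, input_responses: dict) -> dict:
    """Hypothetical helper: build params for retrying a `resources/read` request."""
    params = {**original_params, "inputResponses": input_responses}
    # Assumption: `requestState` is top-level on the result. Echo it only if provided.
    if "requestState" in result:
        params["requestState"] = result["requestState"]
    return params


retry_params = build_retry_params(
    {"uri": "file:///project/src/main.rs"},
    {"requestState": "opaque-state"},  # Hypothetical partial result.
    {"example-input": {}},  # Hypothetical placeholder, not the real shape.
)
```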

Alternatively, if the resource's `uri` uses the `https://` scheme, clients may fetch the resource directly from the web instead of sending `resources/read`. See the [Common URI Schemes section](#common-uri-schemes) for more information.
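
A client could make that choice as in this sketch, where `access_route` and the `can_fetch_web` flag (whether the client is able and permitted to make web requests) are hypothetical.

```python
from urllib.parse import urlsplit


def access_route(uri: str, can_fetch_web: bool) -> str:
    """Hypothetical helper: choose how to retrieve a resource."""
    # urlsplit lowercases the scheme, so "HTTPS://..." also matches.
    if can_fetch_web and urlsplit(uri).scheme == "https":
        return "direct"
    return "resources/read"
```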

### Resource Templates

Resource templates allow servers to expose parameterized resources using
[URI templates](https://datatracker.ietf.org/doc/html/rfc6570). Template arguments may be
auto-completed through [the completion API](/specification/2026-07-28/server/utilities/completion).
To discover available templates, clients send a `resources/templates/list` request.
This operation supports [pagination](/specification/2026-07-28/server/utilities/pagination) and [caching](/specification/2026-07-28/server/utilities/caching).

**Request:**

```json theme={null}
{
  "jsonrpc": "2.0",
  "id": 3,
  "method": "resources/templates/list",
  "params": {
    "cursor": "optional-cursor-value"
  }
}
```

**Response:**

```json theme={null}
{
  "jsonrpc": "2.0",
  "id": 3,
  "result": {
    "resultType": "complete",
    "resourceTemplates": [
      {
        "uriTemplate": "file:///{path}",
        "name": "Project Files",
        "title": "📁 Project Files",
        "description": "Access files in the project directory",
        "mimeType": "application/octet-stream",
        "icons": [
          {
            "src": "https://example.com/folder-icon.png",
            "mimeType": "image/png",
            "sizes": ["48x48"]
          }
        ]
      }
    ],
    "nextCursor": "next-page-cursor",
    "ttlMs": 300000,
    "cacheScope": "public"
  }
}
```
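
To turn a template into a concrete URI, the client expands its variables. This sketch
covers only RFC 6570 simple string expansion of single variables (`{var}`), not the full
template grammar; `expand_simple` is a hypothetical helper.

```python
import re
from urllib.parse import quote


def expand_simple(template: str, variables: dict) -> str:
    """Hypothetical helper: expand `{var}` expressions with string values."""

    def substitute(match):
        # Undefined variables expand to the empty string. safe="" percent-encodes
        # everything except unreserved characters, including "/".
        return quote(variables.get(match.group(1), ""), safe="")

    return re.sub(r"\{([A-Za-z0-9_]+)\}", substitute, template)


uri = expand_simple("file:///{path}", {"path": "src/main.rs"})
# uri == "file:///src%2Fmain.rs"
```

Simple expansion encodes `/` as `%2F`, so a server using `{path}` needs to percent-decode
the value. RFC 6570 reserved expansion (`{+path}`) keeps slashes intact.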

### List Changed Notification

When the list of available resources changes, servers that declared the `listChanged`
capability **SHOULD** send a notification to clients that have opened a
[`subscriptions/listen`][subscriptions] stream with `resourcesListChanged: true`:

```json theme={null}
{
  "jsonrpc": "2.0",
  "method": "notifications/resources/list_changed",
  "params": {
    "_meta": {
      "io.modelcontextprotocol/subscriptionId": "listen-1"
    }
  }
}
```
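
On the server side, this amounts to notifying only the streams that opted in. A minimal
sketch, assuming the server tracks open streams as a hypothetical mapping from
subscription ID to the filter the client requested.

```python
SUBSCRIPTION_ID = "io.modelcontextprotocol/subscriptionId"


def list_changed_notifications(streams: dict) -> list:
    """Build one notification per stream that set `resourcesListChanged: true`."""
    return [
        {
            "jsonrpc": "2.0",
            "method": "notifications/resources/list_changed",
            "params": {"_meta": {SUBSCRIPTION_ID: subscription_id}},
        }
        for subscription_id, requested in streams.items()
        if requested.get("resourcesListChanged") is True
    ]


# Hypothetical open streams: only "listen-1" opted in to list changes.
outgoing = list_changed_notifications({
    "listen-1": {"resourcesListChanged": True},
    "listen-2": {"resourceSubscriptions": ["file:///project/src/main.rs"]},
})
```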

### Subscriptions

Clients subscribe to change notifications for specific resources by sending a
[`subscriptions/listen`][subscriptions-listen] request with the resource URIs listed in
`notifications.resourceSubscriptions`. The server delivers
`notifications/resources/updated` on the resulting stream whenever a watched resource
changes:

```json theme={null}
{
  "jsonrpc": "2.0",
  "method": "notifications/resources/updated",
  "params": {
    "_meta": { "io.modelcontextprotocol/subscriptionId": 4 },
    "uri": "file:///project/src/main.rs"
  }
}
```

See [Subscriptions][subscriptions] for the full protocol mechanics (acknowledgment,
`subscriptionId` correlation, and cancellation).
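
The notification carries the URI but not the new contents, so the client re-reads the
resource (see [Message Flow](#message-flow)). In this sketch both function names are
hypothetical, `notifications` is assumed to sit directly under `params`, and request
`_meta` is omitted as elsewhere on this page.

```python
from typing import Optional, Union

SUBSCRIPTION_ID = "io.modelcontextprotocol/subscriptionId"


def listen_request(request_id: int, uris: list) -> dict:
    """Build a request that watches the given resource URIs."""
    return {
        "jsonrpc": "2.0",
        "id": request_id,
        "method": "subscriptions/listen",
        # Assumption: the `notifications` filter sits directly under `params`.
        "params": {"notifications": {"resourceSubscriptions": list(uris)}},
    }


def reread_request(
    message: dict, subscription_id: Union[int, str], request_id: int
) -> Optional[dict]:
    """Return a `resources/read` request if the message is an update for this subscription."""
    if message.get("method") != "notifications/resources/updated":
        return None
    params = message["params"]
    if params.get("_meta", {}).get(SUBSCRIPTION_ID) != subscription_id:
        return None  # The update belongs to a different subscription.
    return {
        "jsonrpc": "2.0",
        "id": request_id,
        "method": "resources/read",
        "params": {"uri": params["uri"]},
    }
```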

[subscriptions-listen]: /specification/2026-07-28/schema#subscriptionslistenrequest

[subscriptions]: /specification/2026-07-28/basic/patterns/subscriptions

## Message Flow

```mermaid theme={null}
sequenceDiagram
    participant Client
    participant Server

    Note over Client,Server: Resource Discovery
    Client->>Server: resources/list
    Server-->>Client: List of resources

    Note over Client,Server: Resource Template Discovery
    Client->>Server: resources/templates/list
    Server-->>Client: List of resource templates

    Note over Client,Server: Resource Access
    Client->>Server: resources/read
    Server-->>Client: Resource contents

    Note over Client,Server: Subscribe to changes
    Client->>Server: subscriptions/listen (resourceSubscriptions)
    Server--)Client: notifications/subscriptions/acknowledged

    Note over Client,Server: Resource updated
    Server--)Client: notifications/resources/updated
    Client->>Server: resources/read
    Server-->>Client: Updated contents
```

## Data Types

### Resource

A resource definition includes:

* `uri`: Unique identifier for the resource
* `name`: Name of the resource
* `title`: Optional human-readable name of the resource for display purposes
* `description`: Optional description
* `icons`: Optional array of icons for display in user interfaces
* `mimeType`: Optional MIME type
* `annotations`: Optional [annotations](#annotations)
* `size`: Optional size in bytes
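
The fields above can be modeled as a small record type. This is an illustrative sketch,
not an SDK type; it assumes unset optional fields are omitted from the JSON rather than
sent as `null`.

```python
from dataclasses import asdict, dataclass
from typing import Optional


@dataclass
class Resource:
    """Hypothetical model; field names match the wire format."""

    uri: str
    name: str
    title: Optional[str] = None
    description: Optional[str] = None
    icons: Optional[list] = None
    mimeType: Optional[str] = None
    annotations: Optional[dict] = None
    size: Optional[int] = None  # Bytes.

    def to_json(self) -> dict:
        # Assumption: omit unset fields. Testing for None keeps a valid size of 0.
        return {key: value for key, value in asdict(self).items() if value is not None}
```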

### Resource Template

A resource template definition includes:

* `uriTemplate`: [URI template](https://datatracker.ietf.org/doc/html/rfc6570) for constructing resource URIs
* `name`: Name of the resource template
* `title`: Optional human-readable name of the resource template for display purposes
* `description`: Optional description
* `icons`: Optional array of icons for display in user interfaces
* `mimeType`: Optional MIME type, only included if all resources that match the template have the same type
* `annotations`: Optional [annotations](#annotations)
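
The `mimeType` rule can be sketched as follows, assuming the server is able to enumerate
the resources that match a template; `template_mime_type` is a hypothetical helper.

```python
from typing import Optional


def template_mime_type(matching_resources: list) -> Optional[str]:
    """Return the shared MIME type, or None if the field should be omitted."""
    # A resource with no `mimeType` contributes None, so it cannot agree with a typed one.
    types = {resource.get("mimeType") for resource in matching_resources}
    return types.pop() if len(types) == 1 else None
```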

### Resource Contents

Resources can contain either text data (in the `text` field) or base64-encoded binary data (in the `blob` field):

#### Text Content

```json theme={null}
{
  "uri": "file:///example.txt",
  "mimeType": "text/plain",
  "text": "Resource content"
}
```

#### Binary Content

```json theme={null}
{
  "uri": "file:///example.png",
  "mimeType": "image/png",
  "blob": "base64-encoded-data"
}
```
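
A sketch of converting between raw bytes and these two shapes. Choosing `text` for
`text/*` types that decode as UTF-8 is an assumed heuristic, not a protocol rule, and
both function names are hypothetical.

```python
import base64


def to_contents(uri: str, mime_type: str, data: bytes) -> dict:
    """Encode bytes as a text or binary contents entry."""
    # Assumption: treat text/* types as text when they are valid UTF-8.
    if mime_type.startswith("text/"):
        try:
            return {"uri": uri, "mimeType": mime_type, "text": data.decode("utf-8")}
        except UnicodeDecodeError:
            pass  # Fall back to the binary form.
    blob = base64.b64encode(data).decode("ascii")
    return {"uri": uri, "mimeType": mime_type, "blob": blob}


def to_bytes(contents: dict) -> bytes:
    """Recover the bytes from either form, rejecting malformed base64."""
    if "text" in contents:
        return contents["text"].encode("utf-8")
    return base64.b64decode(contents["blob"], validate=True)
```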

### Annotations

Resources, resource templates, and content blocks support optional annotations that hint to clients how to use or display the resource:

* **`audience`**: An array indicating the intended audience(s) for this resource. Valid values are `"user"` and `"assistant"`. For example, `["user", "assistant"]` indicates content useful for both.
* **`priority`**: A number from 0.0 to 1.0 indicating the importance of this resource. A value of 1 means "most important" (effectively required), while 0 means "least important" (entirely optional).
* **`lastModified`**: An ISO 8601 formatted timestamp indicating when the resource was last modified (e.g., `"2025-01-12T15:00:58Z"`).

Example resource with annotations:

```json theme={null}
{
  "uri": "file:///project/README.md",
  "name": "README.md",
  "title": "Project Documentation",
  "mimeType": "text/markdown",
  "annotations": {
    "audience": ["user"],
    "priority": 0.8,
    "lastModified": "2025-01-12T15:00:58Z"
  }
}
```

Clients can use these annotations to:

* Filter resources based on their intended audience
* Prioritize which resources to include in context
* Display modification times or sort by recency
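
These uses can be combined as in the following sketch. The fallbacks for missing
annotations (visible to every audience, priority 0.5, oldest timestamp) are assumptions
not defined on this page, and `select_for_context` is a hypothetical helper.

```python
from datetime import datetime


def select_for_context(resources: list, audience: str) -> list:
    """Filter by audience, then sort by priority and recency, highest first."""

    def visible(resource: dict) -> bool:
        intended = resource.get("annotations", {}).get("audience")
        return intended is None or audience in intended  # Assumption: unset means all.

    def rank(resource: dict) -> tuple:
        annotations = resource.get("annotations", {})
        modified = annotations.get("lastModified")
        timestamp = 0.0  # Assumption: resources without a timestamp sort as oldest.
        if modified:
            # Rewrite "Z" because fromisoformat accepts it only from Python 3.11.
            timestamp = datetime.fromisoformat(modified.replace("Z", "+00:00")).timestamp()
        return (annotations.get("priority", 0.5), timestamp)  # Assumed default priority.

    return sorted(filter(visible, resources), key=rank, reverse=True)
```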

## Common URI Schemes

The protocol defines several standard URI schemes. This list is not exhaustive;
implementations are free to use additional, custom URI schemes.

### https://

Used to represent a resource available on the web.

Servers **SHOULD** use this scheme only when the client is able to fetch and load the
resource directly from the web on its own, without reading the resource through the
MCP server.

For other use cases, servers **SHOULD** prefer to use another URI scheme, or define a
custom one, even if the server will itself be downloading resource contents over the
internet.

### file://

Used to identify resources that behave like a filesystem. However, the resources do not
need to map to an actual physical filesystem.

MCP servers **MAY** identify `file://` resources with an
[XDG MIME type](https://specifications.freedesktop.org/shared-mime-info-spec/0.14/ar01s02.html#id-1.3.14),
like `inode/directory`, to represent non-regular files (such as directories) that don’t
otherwise have a standard MIME type.
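
For a server backed by a real filesystem, the lookup might look like this sketch. The
extension-based guess and the `application/octet-stream` fallback are assumptions, and
`mime_type_for` is a hypothetical helper.

```python
import mimetypes
from pathlib import Path


def mime_type_for(path: Path) -> str:
    """Return an XDG type for directories, otherwise a guess from the file name."""
    if path.is_dir():
        return "inode/directory"
    guessed, _encoding = mimetypes.guess_type(path.name)
    # Assumption: unknown extensions are reported as generic binary data.
    return guessed or "application/octet-stream"
```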

### git://

Used to identify resources for Git version control integration.

### Custom URI Schemes

Custom URI schemes **MUST** conform to [RFC 3986](https://datatracker.ietf.org/doc/html/rfc3986),
taking the above guidance into account.
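
RFC 3986 defines a scheme as a letter followed by any number of letters, digits, `+`, `-`,
or `.`. This sketch checks only that rule, not the rest of the URI; `has_valid_scheme` and
the `my-app` scheme are hypothetical.

```python
import re

# RFC 3986, section 3.1: scheme = ALPHA *( ALPHA / DIGIT / "+" / "-" / "." )
SCHEME = re.compile(r"[A-Za-z][A-Za-z0-9+.\-]*")


def has_valid_scheme(uri: str) -> bool:
    """Check the text before the first colon against the scheme grammar."""
    scheme, separator, _rest = uri.partition(":")
    return separator == ":" and SCHEME.fullmatch(scheme) is not None


is_valid = has_valid_scheme("my-app://tickets/42")  # Hypothetical custom scheme.
```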

## Error Handling

If the requested resource does not exist, servers **MUST** return a JSON-RPC error with
code `-32602` (Invalid Params). Servers **SHOULD** return `-32603` for internal errors.

For backwards compatibility, clients **SHOULD** also accept `-32002` as a
resource-not-found error, because earlier protocol versions used this code.

Servers **MUST NOT** return an empty `contents` array for a non-existent resource. An empty array is ambiguous: it could mean that the resource exists but has no content, or that it doesn't exist at all.

Example error:

```json theme={null}
{
  "jsonrpc": "2.0",
  "id": 5,
  "error": {
    "code": -32602,
    "message": "Resource not found",
    "data": {
      "uri": "file:///nonexistent.txt"
    }
  }
}
```
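
Both sides of these rules can be sketched together. The `store` mapping (URI to text) and
both function names are hypothetical, and the caching values are copied from the
`resources/read` example.

```python
INVALID_PARAMS = -32602
LEGACY_NOT_FOUND = -32002  # Used by earlier protocol versions.


def handle_read(request: dict, store: dict) -> dict:
    """Server side: return contents, or an error for an unknown URI."""
    uri = request["params"]["uri"]
    response = {"jsonrpc": "2.0", "id": request["id"]}
    if uri not in store:
        response["error"] = {
            "code": INVALID_PARAMS,
            "message": "Resource not found",
            "data": {"uri": uri},
        }
        return response
    # An existing but empty resource still yields one entry, with empty text.
    response["result"] = {
        "resultType": "complete",
        "contents": [{"uri": uri, "mimeType": "text/plain", "text": store[uri]}],
        "ttlMs": 60000,
        "cacheScope": "private",
    }
    return response


def may_be_not_found(response: dict) -> bool:
    """Client side: accept both the current and the legacy code."""
    return response.get("error", {}).get("code") in (INVALID_PARAMS, LEGACY_NOT_FOUND)
```

Because `-32602` is the general JSON-RPC "Invalid params" code, it can also signal other
malformed parameters, so the code alone does not prove the resource is missing.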

## Security Considerations

1. Servers **MUST** validate all resource URIs
2. Access controls **SHOULD** be implemented for sensitive resources
3. Binary data **MUST** be properly encoded (base64 in the `blob` field)
4. Resource permissions **SHOULD** be checked before operations
5. Servers **MUST** sanitize file paths to prevent directory traversal attacks
   when serving `file://` resources
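
For `file://` resources, URI validation and path sanitization can be sketched as follows.
It assumes URI paths are interpreted relative to a server-chosen root directory on a POSIX
filesystem; `resolve_file_uri` is a hypothetical helper.

```python
from pathlib import Path
from urllib.parse import unquote, urlsplit


def resolve_file_uri(uri: str, root: Path) -> Path:
    """Map a file:// URI to a path, rejecting anything outside `root`."""
    parts = urlsplit(uri)
    if parts.scheme != "file" or parts.netloc:
        raise ValueError("expected a file URI with an empty authority")
    root = root.resolve()
    # Decode before resolving so that encoded segments such as %2e%2e are caught.
    # Assumption: the URI path is relative to `root`.
    relative = unquote(parts.path).lstrip("/")
    # resolve() collapses ".." segments and follows symlinks.
    candidate = (root / relative).resolve()
    if candidate != root and root not in candidate.parents:
        raise ValueError("path escapes the served directory")
    return candidate
```

Comparing resolved paths rather than string prefixes avoids accepting a sibling such as
`/srv/project-backup` for a root of `/srv/project`. The sketch does not guard against the
filesystem changing between the check and the subsequent open.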