# Tools
Source: https://modelcontextprotocol.io/specification/2026-07-28/server/tools

The Model Context Protocol (MCP) allows servers to expose tools that can be invoked by
language models. Tools enable models to interact with external systems, such as querying
databases, calling APIs, or performing computations. Each tool is uniquely identified by
a name and includes metadata describing its schema.

> [!NOTE]
>
> For brevity, the request examples on this page omit the `_meta` request
> metadata (`io.modelcontextprotocol/protocolVersion`,
> `io.modelcontextprotocol/clientInfo`, and
> `io.modelcontextprotocol/clientCapabilities`). Every request **MUST** include
> the required `_meta` fields; see
> [`_meta`](/specification/2026-07-28/basic/index#_meta).

## User Interaction Model

Tools in MCP are designed to be **model-controlled**, meaning that the language model can
discover and invoke tools automatically based on its contextual understanding and the
user's prompts.

However, implementations are free to expose tools through any interface pattern that
suits their needs. The protocol itself does not mandate a specific user interaction
model.

> [!WARNING]
>
> For trust & safety and security, there **SHOULD** always
> be a human in the loop with the ability to deny tool invocations.
>
> Applications **SHOULD**:
>
> * Provide UI that makes clear which tools are being exposed to the AI model
> * Insert clear visual indicators when tools are invoked
> * Present confirmation prompts to the user for operations, to ensure a human is in the
>   loop

## Capabilities

Servers that support tools **MUST** declare the `tools` capability:

```json theme={null}
{
  "capabilities": {
    "tools": {
      "listChanged": true
    }
  }
}
```

`listChanged` indicates whether the server will emit notifications when the list of
available tools changes.

Servers that declare the `tools` capability **MUST** respond to `tools/list` requests
with the set of tools currently available to the requesting client. This set **MAY** be
empty and **MAY** change over time (see
[List Changed Notification](#list-changed-notification)), but **MUST NOT** vary
per-connection or as a side effect of other requests on the connection. Because
credentials are per-request input rather than connection state, the set **MAY** vary by
the authorization presented on the request (for example, returning only the tools that
the caller's granted scopes permit).

Servers **SHOULD** return tools in a deterministic order (i.e., the same ordering across
requests when the underlying set of tools has not changed). Deterministic ordering enables
clients to reliably cache the tool list and improves LLM prompt cache hit rates when tools
are included in model context.
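
A minimal, non-normative sketch of a `tools/list` handler that filters by per-request
authorization and orders deterministically. `RegisteredTool`, `required_scope`, and
`list_tools` are hypothetical names, sorting by `name` is one possible ordering, and
pagination and caching fields are omitted.

```python
from dataclasses import dataclass
from typing import Optional


@dataclass(frozen=True)
class RegisteredTool:
    # Hypothetical server-side record; only `definition` goes on the wire.
    definition: dict
    required_scope: Optional[str] = None  # Assumption: None means visible to everyone.


def list_tools(registry: list, granted_scopes: set) -> dict:
    """Build a tools/list result from this request's scopes only."""
    visible = [
        tool.definition
        for tool in registry
        if tool.required_scope is None or tool.required_scope in granted_scopes
    ]
    # Sorting by name yields the same order whenever the visible set is the same.
    visible.sort(key=lambda definition: definition["name"])
    return {"resultType": "complete", "tools": visible}
```

The result depends only on the registry and the scopes passed in, so no connection state
can influence it.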

## Protocol Messages

### Listing Tools

To discover available tools, clients send a `tools/list` request. This operation supports
[pagination](/specification/2026-07-28/server/utilities/pagination) and [caching](/specification/2026-07-28/server/utilities/caching).

**Request:**

```json theme={null}
{
  "jsonrpc": "2.0",
  "id": 1,
  "method": "tools/list",
  "params": {
    "cursor": "optional-cursor-value"
  }
}
```

**Response:**

```json theme={null}
{
  "jsonrpc": "2.0",
  "id": 1,
  "result": {
    "resultType": "complete",
    "tools": [
      {
        "name": "get_weather",
        "title": "Weather Information Provider",
        "description": "Get current weather information for a location",
        "inputSchema": {
          "type": "object",
          "properties": {
            "location": {
              "type": "string",
              "description": "City name or zip code"
            }
          },
          "required": ["location"]
        },
        "icons": [
          {
            "src": "https://example.com/weather-icon.png",
            "mimeType": "image/png",
            "sizes": ["48x48"]
          }
        ]
      }
    ],
    "nextCursor": "next-page-cursor",
    "ttlMs": 300000,
    "cacheScope": "public"
  }
}
```
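
A client can collect the full tool list by following `nextCursor`. This non-normative
sketch assumes a hypothetical `send` callable that performs one JSON-RPC round trip and
assumes that a missing `nextCursor` marks the last page. `_meta` and error handling are
omitted.

```python
import itertools
from typing import Callable


def list_all_tools(send: Callable[[dict], dict]) -> list:
    """Fetch every page of tools/list. `send` is a hypothetical transport function."""
    tools = []
    cursor = None
    for request_id in itertools.count(1):
        # The first request carries no cursor; later ones echo the server's value unchanged.
        params = {} if cursor is None else {"cursor": cursor}
        response = send(
            {"jsonrpc": "2.0", "id": request_id, "method": "tools/list", "params": params}
        )
        result = response["result"]
        tools.extend(result["tools"])
        cursor = result.get("nextCursor")
        if cursor is None:  # Assumption: no cursor means no more pages.
            return tools
```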

### Calling Tools

To invoke a tool, clients send a `tools/call` request:

**Request:**

```json theme={null}
{
  "jsonrpc": "2.0",
  "id": 2,
  "method": "tools/call",
  "params": {
    "name": "get_weather",
    "arguments": {
      "location": "New York"
    }
  }
}
```

**Response:**

```json theme={null}
{
  "jsonrpc": "2.0",
  "id": 2,
  "result": {
    "resultType": "complete",
    "content": [
      {
        "type": "text",
        "text": "Current weather in New York:\nTemperature: 72°F\nConditions: Partly cloudy"
      }
    ],
    "isError": false
  }
}
```

If the response to a `tools/call` request is lost, the tool may already have run, and calling it again can repeat its effects. For tools from trusted servers, the `readOnlyHint` and `idempotentHint` [annotations](/specification/2026-07-28/schema#toolannotations) can help clients decide whether a retry is safe.
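
One conservative retry policy, as a non-normative sketch. The function name and the
`server_trusted` flag are hypothetical, and treating a missing hint as false is an
assumption made here to err on the side of not repeating side effects.

```python
def is_retry_safe(tool: dict, server_trusted: bool) -> bool:
    """Hypothetical policy: may a lost tools/call be resent automatically?"""
    if not server_trusted:
        # Hints from an untrusted server are ignored.
        return False
    annotations = tool.get("annotations") or {}
    # Assumption: anything other than an explicit `true` counts as "not safe".
    return (
        annotations.get("readOnlyHint") is True
        or annotations.get("idempotentHint") is True
    )
```

When this returns `False`, a client could ask the user before calling the tool again.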

### Input Required Tool Results

Servers **MAY** respond to `tools/call` with an [`InputRequiredResult`](/specification/2026-07-28/basic/patterns/mrtr#inputrequiredresult) to indicate that additional input is needed before the tool call can be completed. This follows the [multi round-trip requests](/specification/2026-07-28/basic/patterns/mrtr#multi-round-trip-requests) mechanism.

When retrying the request with input responses, clients include `inputResponses` and, if provided by the server, `requestState` in the request parameters:

**Input Required Response:**

```json theme={null}
{
  "jsonrpc": "2.0",
  "id": 2,
  "result": {
    "resultType": "input_required",
    "inputRequests": {
      "github_login": {
        "method": "elicitation/create",
        "params": {
          "mode": "form",
          "message": "Please provide your GitHub username",
          "requestedSchema": {
            "type": "object",
            "properties": {
              "name": { "type": "string" }
            },
            "required": ["name"]
          }
        }
      }
    },
    "requestState": "eyJsb2NhdGlvbiI6Ik5ldyBZb3JrIn0..."
  }
}
```

**Retry with Input Responses:**

```json theme={null}
{
  "jsonrpc": "2.0",
  "id": 3,
  "method": "tools/call",
  "params": {
    "name": "get_weather",
    "arguments": {
      "location": "New York"
    },
    "inputResponses": {
      "github_login": {
        "action": "accept",
        "content": {
          "name": "octocat"
        }
      }
    },
    "requestState": "eyJsb2NhdGlvbiI6Ik5ldyBZb3JrIn0..."
  }
}
```

The retry **MUST** use a different JSON-RPC `id` from the initial request.
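
A non-normative sketch of how a client might derive the retry from the original request.
`build_retry` and its parameters are hypothetical, and collecting `responses` from the
user is assumed to happen elsewhere.

```python
import copy


def build_retry(original: dict, result: dict, responses: dict, new_id) -> dict:
    """Hypothetical helper: turn an input_required result into a retry request."""
    if result.get("resultType") != "input_required":
        raise ValueError("result does not request input")
    if new_id == original["id"]:
        raise ValueError("retry needs a fresh JSON-RPC id")

    retry = copy.deepcopy(original)  # Keeps `name` and `arguments` unchanged.
    retry["id"] = new_id
    retry["params"]["inputResponses"] = responses
    if "requestState" in result:
        # Echo the server's value without inspecting it.
        retry["params"]["requestState"] = result["requestState"]
    else:
        # Drop any value left over from an earlier round.
        retry["params"].pop("requestState", None)
    return retry
```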

### List Changed Notification

When the list of available tools changes, servers that declared the `listChanged`
capability **SHOULD** send a notification to clients that have opened a
[`subscriptions/listen`](/specification/2026-07-28/basic/patterns/subscriptions) stream with
`toolsListChanged: true`:

```json theme={null}
{
  "jsonrpc": "2.0",
  "method": "notifications/tools/list_changed",
  "params": {
    "_meta": {
      "io.modelcontextprotocol/subscriptionId": "listen-1"
    }
  }
}
```
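
The notification carries no tool definitions, so a client refreshes its view with another
`tools/list` request. A non-normative sketch, assuming a hypothetical `fetch` callable
that returns the full tool list and ignoring `ttlMs` expiry:

```python
from typing import Callable, Optional


class ToolListCache:
    """Hypothetical client-side cache invalidated by list_changed notifications."""

    def __init__(self, fetch: Callable[[], list]):
        self._fetch = fetch  # Assumption: issues tools/list and returns all tools.
        self._tools: Optional[list] = None

    def tools(self) -> list:
        # Fetch lazily, so a burst of notifications causes only one refetch.
        if self._tools is None:
            self._tools = self._fetch()
        return self._tools

    def on_notification(self, message: dict) -> None:
        if message.get("method") == "notifications/tools/list_changed":
            self._tools = None
```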

## Message Flow

```mermaid theme={null}
sequenceDiagram
    participant LLM
    participant Client
    participant Server

    Note over Client,Server: Discovery
    Client->>Server: tools/list
    Server-->>Client: List of tools

    Note over Client,LLM: Tool Selection
    LLM->>Client: Select tool to use

    Note over Client,Server: Invocation
    Client->>Server: tools/call
    Server-->>Client: Tool result
    Client->>LLM: Process result

    opt listChanged
      Client->>Server: subscriptions/listen (toolsListChanged: true)
      Server--)Client: notifications/subscriptions/acknowledged
      Note over Client,Server: Updates
      Server--)Client: notifications/tools/list_changed
      Client->>Server: tools/list
      Server-->>Client: Updated tools
    end
```

## Data Types

### Tool

A tool definition includes:

* `name`: Unique identifier for the tool
* `title`: Optional human-readable name of the tool for display purposes
* `description`: Optional human-readable description of functionality
* `icons`: Optional array of icons for display in user interfaces
* `inputSchema`: JSON Schema defining expected parameters
  * Follows the [JSON Schema usage guidelines](/specification/2026-07-28/basic#json-schema-usage)
  * Defaults to 2020-12 if no `$schema` field is present
  * **MUST** be a valid JSON Schema object (not `null`)
  * For tools with no parameters, use one of these valid approaches:
    * `{ "type": "object", "additionalProperties": false }` - **Recommended**: explicitly accepts only empty objects
    * `{ "type": "object" }` - accepts any object (including with properties)
  * Properties **MAY** include an [`x-mcp-header`](#x-mcp-header) annotation to expose
    parameter values as HTTP headers
* `outputSchema`: Optional JSON Schema defining expected output structure
  * Follows the [JSON Schema usage guidelines](/specification/2026-07-28/basic#json-schema-usage)
  * Defaults to 2020-12 if no `$schema` field is present
* `annotations`: Optional properties describing tool behavior

> [!WARNING]
>
> For trust & safety and security, clients **MUST** consider tool annotations to
> be untrusted unless they come from trusted servers.

#### Tool Names

* Tool names **SHOULD** be between 1 and 128 characters in length (inclusive).
* Tool names **SHOULD** be considered case-sensitive.
* Tool names **SHOULD** contain only the following characters: uppercase and lowercase ASCII letters (A-Z, a-z), digits
  (0-9), underscore (\_), hyphen (-), and dot (.).
* Tool names **SHOULD NOT** contain spaces, commas, or other special characters.
* Tool names **SHOULD** be unique within a server.
* Example valid tool names:
  * `getUser`
  * `DATA_EXPORT_v2`
  * `admin.tools.list`
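
The length and character recommendations can be expressed as a single pattern. This is a
non-normative sketch and `is_recommended_name` is a hypothetical helper. Because these
rules are **SHOULD**-level, a failed check suggests a warning rather than a hard error.

```python
import re

# ASCII letters, digits, underscore, dot, and hyphen; 1 to 128 characters.
TOOL_NAME = re.compile(r"[A-Za-z0-9_.-]{1,128}")


def is_recommended_name(name: str) -> bool:
    """Hypothetical helper: does `name` follow the naming recommendations?"""
    # fullmatch anchors both ends and also rejects a trailing newline.
    return TOOL_NAME.fullmatch(name) is not None
```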

> [!NOTE]
>
> Tool name uniqueness is scoped to a single server. Clients or proxies that
> aggregate tools from multiple servers **MAY** encounter naming collisions (for
> example, two servers each exposing a `search` tool) and **SHOULD** implement a
> disambiguation strategy such as prefixing tool names with a server identifier.
>
> The server `name` (from `serverInfo`) is not guaranteed to be unique across
> servers and **SHOULD NOT** be relied upon for disambiguation.
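
One possible prefixing strategy, as a non-normative sketch. It assumes the aggregator
assigns its own unique, dot-free identifier to each server (for example, from its
configuration) instead of using `serverInfo`. `build_routes` and the `.` separator are
illustrative choices.

```python
def build_routes(servers: dict) -> dict:
    """Hypothetical helper: map exposed names to (server_id, original_name)."""
    routes = {}
    for server_id, tools in servers.items():
        # Assumption: dot-free ids keep "<id>.<name>" unambiguous across servers.
        if "." in server_id:
            raise ValueError(f"server id must not contain '.': {server_id}")
        for tool in tools:
            routes[f"{server_id}.{tool['name']}"] = (server_id, tool["name"])
    return routes
```

On `tools/call`, the aggregator looks up the exposed name and forwards the original name.
A long prefix can push a name past the recommended 128 characters, which this sketch does
not check.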

#### x-mcp-header

The `x-mcp-header` extension property allows servers to designate specific tool
parameters to be mirrored into HTTP headers when using the
[Streamable HTTP transport](/specification/2026-07-28/basic/transports/streamable-http#custom-headers-from-tool-parameters).
This enables network intermediaries (load balancers, proxies, WAFs) to route and process
requests based on parameter values without parsing the request body.

The `x-mcp-header` property is placed directly within the JSON Schema of the property to
be mirrored. Its value specifies the name portion of the resulting `Mcp-Param-{name}`
HTTP header.

**Constraints on `x-mcp-header` values:**

* **MUST NOT** be empty
* **MUST** match HTTP field-name token syntax (`1*tchar`, [RFC 9110 Section 5.1](https://datatracker.ietf.org/doc/html/rfc9110#section-5.1))
* **MUST NOT** contain control characters, including carriage return (CR, `\r`) or
  line feed (LF, `\n`)
* **MUST** be case-insensitively unique among all `x-mcp-header` values in the
  `inputSchema`
* **MUST** only be applied to parameters with primitive types (integer, string, boolean).
  Parameters with type `number` are not permitted. Integer values **MUST** be within the
  safe range for integers represented as IEEE 754 double-precision floating-point numbers (−2<sup>53</sup>+1 to 2<sup>53</sup>−1)
* **MUST** only be applied to properties that are *statically reachable* from the schema
  root, as defined in
  [Custom Headers from Tool Parameters](/specification/2026-07-28/basic/transports/streamable-http#custom-headers-from-tool-parameters),
  which also defines how header values are extracted from call arguments

Clients using the Streamable HTTP transport **MUST** reject tool definitions where any
`x-mcp-header` value violates these constraints. Rejection means the client **MUST**
exclude the invalid tool from the result of `tools/list`. Clients **SHOULD** log a
warning when rejecting a tool definition, including the tool name and the reason for
rejection. Excluding only the invalid tool ensures that a single malformed definition does not prevent other
valid tools from being used. Clients using other transports (e.g., stdio) **MAY** ignore
`x-mcp-header` annotations entirely.
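
A partial, non-normative sketch of this filtering. The function names are hypothetical.
It checks token syntax, parameter type, and case-insensitive uniqueness along nested
`properties` only; it does not implement the static reachability rule, which is defined
in the transport specification.

```python
import logging
import re
from typing import Optional

log = logging.getLogger(__name__)

# RFC 9110 `1*tchar`. This also rejects empty values and control characters.
TOKEN = re.compile(r"[!#$%&'*+\-.^_`|~0-9A-Za-z]+")
ALLOWED_TYPES = ("integer", "string", "boolean")


def header_violation(schema: dict) -> Optional[str]:
    """Hypothetical check: return a violation message, or None if none is found."""
    seen = set()
    stack = [schema]
    while stack:
        node = stack.pop()
        # Assumption: only `properties` chains are walked.
        for name, prop in node.get("properties", {}).items():
            if not isinstance(prop, dict):
                continue  # Boolean schemas cannot carry annotations.
            if "x-mcp-header" in prop:
                value = prop["x-mcp-header"]
                if not isinstance(value, str) or not TOKEN.fullmatch(value):
                    return f"{name}: value is not a valid token"
                if prop.get("type") not in ALLOWED_TYPES:
                    return f"{name}: type is not integer, string, or boolean"
                if value.lower() in seen:
                    return f"{name}: duplicate header value {value!r}"
                seen.add(value.lower())
            stack.append(prop)
    return None


def filter_tools(tools: list) -> list:
    """Drop invalid tools individually and log the name and reason."""
    valid = []
    for tool in tools:
        reason = header_violation(tool["inputSchema"])
        if reason is None:
            valid.append(tool)
        else:
            log.warning("Rejecting tool %s: %s", tool["name"], reason)
    return valid
```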

**Example tool definition with `x-mcp-header`:**

```json theme={null}
{
  "name": "execute_sql",
  "description": "Execute SQL on Google Cloud Spanner",
  "inputSchema": {
    "type": "object",
    "properties": {
      "region": {
        "type": "string",
        "description": "The region to execute the query in",
        "x-mcp-header": "Region"
      },
      "query": {
        "type": "string",
        "description": "The SQL query to execute"
      }
    },
    "required": ["region", "query"]
  }
}
```

In this example, when the tool is called with `"region": "us-west1"`, the client adds
the header `Mcp-Param-Region: us-west1` to the HTTP request.
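
A simplified, non-normative sketch of that mapping for top-level parameters.
`param_headers` is hypothetical, and `encode_value` is a placeholder for the transport
specification's Value Encoding rules; the transport specification defines
the actual extraction rules.

```python
MAX_SAFE_INTEGER = 2**53 - 1


def param_headers(input_schema: dict, arguments: dict, encode_value) -> dict:
    """Hypothetical helper: mirror annotated top-level arguments into headers."""
    headers = {}
    for name, prop in input_schema.get("properties", {}).items():
        suffix = prop.get("x-mcp-header") if isinstance(prop, dict) else None
        if suffix is None or name not in arguments:
            continue
        value = arguments[name]
        if isinstance(value, int) and abs(value) > MAX_SAFE_INTEGER:
            raise ValueError(f"{name}: integer outside the safe range")
        headers[f"Mcp-Param-{suffix}"] = encode_value(value)
    return headers
```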

> [!WARNING]
>
> Server developers **SHOULD NOT** mark sensitive parameters (passwords, API keys, tokens,
> PII) with `x-mcp-header`, as header values are visible to network intermediaries.

### Tool Result

Tool results may contain [**structured**](#structured-content) or **unstructured** content.

**Unstructured** content is returned in the `content` field of a result and can contain multiple content items of different types.

> [!NOTE]
>
> All content types (text, image, audio, resource links, and embedded resources)
> support optional
> [annotations](/specification/2026-07-28/server/resources#annotations) that
> provide metadata about audience, priority, and modification times. This is the
> same annotation format used by resources and prompts.

#### Text Content

```json theme={null}
{
  "type": "text",
  "text": "Tool result text"
}
```

#### Image Content

```json theme={null}
{
  "type": "image",
  "data": "base64-encoded-data",
  "mimeType": "image/png",
  "annotations": {
    "audience": ["user"],
    "priority": 0.9
  }
}
```

#### Audio Content

```json theme={null}
{
  "type": "audio",
  "data": "base64-encoded-audio-data",
  "mimeType": "audio/wav"
}
```

#### Resource Links

A tool **MAY** return links to [Resources](/specification/2026-07-28/server/resources) to provide additional context
or data. In this case, the tool returns a URI that the client can subscribe to or fetch:

```json theme={null}
{
  "type": "resource_link",
  "uri": "file:///project/src/main.rs",
  "name": "main.rs",
  "description": "Primary application entry point",
  "mimeType": "text/x-rust"
}
```

Resource links support the same [Resource annotations](/specification/2026-07-28/server/resources#annotations) as regular resources to help clients understand how to use them.

> [!NOTE]
>
> Resource links returned by tools are not guaranteed to appear in the results
> of a `resources/list` request.

#### Embedded Resources

[Resources](/specification/2026-07-28/server/resources) **MAY** be embedded to provide additional context
or data using a suitable [URI scheme](/specification/2026-07-28/server/resources#common-uri-schemes). Servers that use embedded resources **SHOULD** implement the `resources` capability:

```json theme={null}
{
  "type": "resource",
  "resource": {
    "uri": "file:///project/src/main.rs",
    "mimeType": "text/x-rust",
    "text": "fn main() {\n    println!(\"Hello world!\");\n}"
  },
  "annotations": {
    "audience": ["user", "assistant"],
    "priority": 0.7,
    "lastModified": "2025-05-03T14:30:00Z"
  }
}
```

Embedded resources support the same [Resource annotations](/specification/2026-07-28/server/resources#annotations) as regular resources to help clients understand how to use them.
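
Because `content` can mix item types, clients typically branch on the `type` field. A
non-normative sketch that reduces each item to one display string; `summarize_content`
and the bracketed placeholder formats are hypothetical, and annotations are ignored.

```python
import base64


def summarize_content(content: list) -> list:
    """Hypothetical helper: produce one display string per content item."""
    lines = []
    for item in content:
        kind = item.get("type")
        if kind == "text":
            lines.append(item["text"])
        elif kind in ("image", "audio"):
            size = len(base64.b64decode(item["data"]))
            lines.append(f"[{kind}: {item['mimeType']}, {size} bytes]")
        elif kind == "resource_link":
            # Only a reference; the client fetches the URI separately if needed.
            lines.append(f"[link: {item['uri']}]")
        elif kind == "resource":
            resource = item["resource"]
            # Fall back to the URI when the resource has no inline text.
            lines.append(resource.get("text", f"[resource: {resource['uri']}]"))
        else:
            # Assumption: unknown types are surfaced instead of dropped silently.
            lines.append(f"[unsupported: {kind}]")
    return lines
```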

#### Structured Content

**Structured** content is returned as a JSON value in the `structuredContent` field of a result. This can be any JSON value (object, array, string, number, boolean, or null) that conforms to the tool's `outputSchema` if one is defined.

For backwards compatibility, a tool that returns structured content **SHOULD** also return the serialized JSON in a `TextContent` block.
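
A non-normative sketch that derives both fields from one value so they cannot drift
apart. `structured_result` is a hypothetical helper name.

```python
import json


def structured_result(value) -> dict:
    """Hypothetical helper: return `value` in structured and serialized form."""
    return {
        "resultType": "complete",
        # Serialized copy for clients that only read `content`.
        # allow_nan=False rejects NaN and Infinity, which are not valid JSON.
        "content": [{"type": "text", "text": json.dumps(value, allow_nan=False)}],
        "structuredContent": value,
    }
```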

> [!NOTE]
>
> `structuredContent` is server-produced result data and is unrelated to LLM
> "structured outputs" (schema-constrained model generation).

#### Output Schema

Tools may also provide an output schema for validation of structured results.
If an output schema is provided:

* Servers **MUST** provide structured results that conform to this schema.
* Clients **SHOULD** validate structured results against this schema.

Example tool with output schema:

```json theme={null}
{
  "name": "get_weather_data",
  "title": "Weather Data Retriever",
  "description": "Get current weather data for a location",
  "inputSchema": {
    "type": "object",
    "properties": {
      "location": {
        "type": "string",
        "description": "City name or zip code"
      }
    },
    "required": ["location"]
  },
  "outputSchema": {
    "type": "object",
    "properties": {
      "temperature": {
        "type": "number",
        "description": "Temperature in celsius"
      },
      "conditions": {
        "type": "string",
        "description": "Weather conditions description"
      },
      "humidity": {
        "type": "number",
        "description": "Humidity percentage"
      }
    },
    "required": ["temperature", "conditions", "humidity"]
  }
}
```

Example valid response for this tool:

```json theme={null}
{
  "jsonrpc": "2.0",
  "id": 5,
  "result": {
    "resultType": "complete",
    "content": [
      {
        "type": "text",
        "text": "{\"temperature\": 22.5, \"conditions\": \"Partly cloudy\", \"humidity\": 65}"
      }
    ],
    "structuredContent": {
      "temperature": 22.5,
      "conditions": "Partly cloudy",
      "humidity": 65
    }
  }
}
```

Example tool with array output schema:

```json theme={null}
{
  "name": "list_users",
  "title": "User List",
  "description": "Returns a list of all users",
  "inputSchema": {
    "type": "object",
    "properties": {}
  },
  "outputSchema": {
    "type": "array",
    "items": {
      "type": "object",
      "properties": {
        "id": { "type": "string" },
        "name": { "type": "string" },
        "email": { "type": "string" }
      },
      "required": ["id", "name", "email"]
    }
  }
}
```

Example valid response for a tool with array output:

```json theme={null}
{
  "jsonrpc": "2.0",
  "id": 6,
  "result": {
    "resultType": "complete",
    "content": [
      {
        "type": "text",
        "text": "Found 2 users: Alice (alice@example.com) and Bob (bob@example.com)."
      }
    ],
    "structuredContent": [
      { "id": "1", "name": "Alice", "email": "alice@example.com" },
      { "id": "2", "name": "Bob", "email": "bob@example.com" }
    ]
  }
}
```

Providing an output schema helps clients and LLMs understand and handle structured tool outputs by:

* Enabling strict schema validation of responses
* Providing type information for better integration with programming languages
* Guiding clients and LLMs in parsing and using the returned data
* Supporting better documentation and developer experience
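
To illustrate client-side validation, the non-normative sketch here covers only the
keywords used in the output schemas above (`type`, `properties`, `required`, `items`).
`conforms` is a hypothetical stand-in for a complete JSON Schema validator, which a real
client would use instead.

```python
def conforms(value, schema: dict) -> bool:
    """Hypothetical validator for a small subset of JSON Schema."""
    expected = schema.get("type")
    if expected == "object":
        if not isinstance(value, dict):
            return False
        if any(key not in value for key in schema.get("required", [])):
            return False
        # Check only the declared properties that are present.
        return all(
            conforms(value[key], sub)
            for key, sub in schema.get("properties", {}).items()
            if key in value
        )
    if expected == "array":
        if not isinstance(value, list):
            return False
        items = schema.get("items")
        return items is None or all(conforms(item, items) for item in value)
    if expected == "number":
        # Exclude bool, which Python treats as an int.
        return isinstance(value, (int, float)) and not isinstance(value, bool)
    if expected == "string":
        return isinstance(value, str)
    raise NotImplementedError(f"type {expected!r} is outside this sketch")
```

A client would call `conforms(result["structuredContent"], tool["outputSchema"])` before
using the data.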

### Schema Examples

#### Tool with Default 2020-12 Schema

```json theme={null}
{
  "name": "calculate_sum",
  "description": "Add two numbers",
  "inputSchema": {
    "type": "object",
    "properties": {
      "a": { "type": "number" },
      "b": { "type": "number" }
    },
    "required": ["a", "b"]
  }
}
```

#### Tool with Explicit draft-07 Schema

```json theme={null}
{
  "name": "calculate_sum",
  "description": "Add two numbers",
  "inputSchema": {
    "$schema": "http://json-schema.org/draft-07/schema#",
    "type": "object",
    "properties": {
      "a": { "type": "number" },
      "b": { "type": "number" }
    },
    "required": ["a", "b"]
  }
}
```

#### Tool with No Parameters

```json theme={null}
{
  "name": "get_current_time",
  "description": "Returns the current server time",
  "inputSchema": {
    "type": "object",
    "additionalProperties": false
  }
}
```

## Stateful Tools

> [!NOTE]
>
> This section is non-normative guidance for tool design. The protocol has no
> concept of a state handle; from the wire's perspective a handle is an ordinary
> string in a tool result and an ordinary argument to subsequent tool calls.

MCP has no protocol-level session, so a server cannot rely on implicit
per-connection state to relate one tool call to the next. Servers that need to
maintain state across calls (a shopping cart, an open browser context, a
database transaction) should do so by returning an explicit handle from a
creation tool and accepting that handle as an argument on subsequent calls.

For example, a server that manages a shopping cart might expose:

```jsonc theme={null}
// → tools/call
{ "name": "create_basket", "arguments": {} }

// ← result
{
  "content": [{ "type": "text", "text": "Created basket bsk_a1b2c3" }],
  "structuredContent": { "basket_id": "bsk_a1b2c3" }
}

// → tools/call
{
  "name": "add_item",
  "arguments": { "basket_id": "bsk_a1b2c3", "sku": "..." }
}
```

The model is responsible for carrying `basket_id` forward; the server stores
the cart contents under that key and looks them up on each call.

When designing handles, servers should consider:

* **Authorization.** For authenticated servers, a handle is a name, not a
  capability. The server should validate the caller's authorization against the
  handle on every call. For unauthenticated servers, where the handle is
  necessarily a bearer token, it should be generated with sufficient entropy
  (e.g., a UUIDv4) and given a bounded lifetime.
* **Opacity.** Handles that encode internal structure invite parsing or
  guessing; opaque identifiers do not.
* **Lifetime.** Because handles outlive any single connection, the server's
  retention policy should be stated in the creation tool's description (e.g.,
  "baskets expire after 24 hours of inactivity") so the model can see it when
  deciding to create state.
* **Expiry errors.** A call against an expired or unknown handle should return
  a tool execution error that says so, so the model can recover by creating a
  new one.
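
These considerations can be combined in a small in-memory sketch of the basket example.
`BasketStore`, the `caller` identity (assumed to come from per-request authentication),
and the injectable `clock` are hypothetical, and the 24-hour lifetime reuses the example
policy above.

```python
import time
import uuid

TTL_SECONDS = 24 * 60 * 60


class BasketStore:
    """Hypothetical in-memory store keyed by opaque handles."""

    def __init__(self, clock=time.monotonic):
        self._clock = clock
        self._baskets = {}

    def create_basket(self, caller: str) -> dict:
        basket_id = f"bsk_{uuid.uuid4().hex}"  # Opaque and hard to guess.
        self._baskets[basket_id] = {"owner": caller, "items": [], "touched": self._clock()}
        return {
            "resultType": "complete",
            "content": [{"type": "text", "text": f"Created basket {basket_id}"}],
            "structuredContent": {"basket_id": basket_id},
        }

    def add_item(self, caller: str, basket_id: str, sku: str) -> dict:
        now = self._clock()
        basket = self._baskets.get(basket_id)
        if basket is not None and now - basket["touched"] > TTL_SECONDS:
            del self._baskets[basket_id]  # Expired through inactivity.
            basket = None
        # Ownership is checked on every call; holding the handle is not enough.
        if basket is None or basket["owner"] != caller:
            text = f"Basket {basket_id} is unknown or expired. Create a new one."
            return {
                "resultType": "complete",
                "content": [{"type": "text", "text": text}],
                "isError": True,
            }
        basket["items"].append(sku)
        basket["touched"] = now
        return {
            "resultType": "complete",
            "content": [{"type": "text", "text": f"Added {sku}"}],
            "isError": False,
        }
```

Returning the same error for unknown, expired, and foreign handles is a design choice
that avoids revealing whether another caller's basket exists.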

## Error Handling

Tools use two error reporting mechanisms:

1. **Protocol Errors** indicate issues with the request structure itself that models are less likely to be able to fix:

   * Unknown tool
   * Malformed requests (requests that fail to satisfy the [`CallToolRequest` schema](/specification/2026-07-28/schema#calltoolrequest))
   * Server errors

   They are returned as standard JSON-RPC errors:

   ```json theme={null}
   {
     "jsonrpc": "2.0",
     "id": 3,
     "error": {
       "code": -32602,
       "message": "Unknown tool: invalid_tool_name"
     }
   }
   ```

2. **Tool Execution Errors** contain actionable feedback that language models can use to self-correct and retry with adjusted parameters:

   * API failures
   * Input validation errors (e.g., date in wrong format, value out of range)
   * Business logic errors

   They are reported in tool results with `isError: true`:

   ```json theme={null}
   {
     "jsonrpc": "2.0",
     "id": 4,
     "result": {
       "resultType": "complete",
       "content": [
         {
           "type": "text",
           "text": "Invalid departure date: must be in the future. Current date is 08/08/2025."
         }
       ],
       "isError": true
     }
   }
   ```
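
A non-normative sketch of a server choosing between the two mechanisms. `ToolError`,
`handle_call`, and the `handlers` mapping are hypothetical, request schema validation is
omitted, and using the standard JSON-RPC internal error code `-32603` for unexpected
failures is an assumption.

```python
class ToolError(Exception):
    """Hypothetical exception carrying feedback the model can act on."""


def handle_call(request: dict, handlers: dict) -> dict:
    envelope = {"jsonrpc": "2.0", "id": request["id"]}
    params = request["params"]
    handler = handlers.get(params["name"])
    if handler is None:
        # Protocol error: the request names a tool that does not exist.
        message = f"Unknown tool: {params['name']}"
        return {**envelope, "error": {"code": -32602, "message": message}}
    try:
        text, is_error = handler(params.get("arguments", {})), False
    except ToolError as exc:
        # Tool execution error: returned as a result with isError set.
        text, is_error = str(exc), True
    except Exception:
        # Assumption: unexpected failures map to -32603 without leaking details.
        return {**envelope, "error": {"code": -32603, "message": "Internal error"}}
    result = {
        "resultType": "complete",
        "content": [{"type": "text", "text": text}],
        "isError": is_error,
    }
    return {**envelope, "result": result}
```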

Clients **MAY** provide protocol errors to language models, though these are less likely to result in successful recovery.
Clients **SHOULD** provide tool execution errors to language models to enable self-correction.
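
On the client side, that guidance might look like this non-normative sketch.
`feedback_for_model`, its flag, and the message prefixes are hypothetical, and only text
content from complete results is considered.

```python
from typing import Optional


def feedback_for_model(response: dict, include_protocol_errors: bool = False) -> Optional[str]:
    """Hypothetical helper: text to show the model, or None to withhold it."""
    if "error" in response:
        # Forwarding protocol errors is optional, so it is opt-in here.
        if include_protocol_errors:
            return f"Protocol error: {response['error']['message']}"
        return None
    result = response["result"]
    text = "\n".join(
        item["text"] for item in result.get("content", []) if item.get("type") == "text"
    )
    # Execution errors are always forwarded so the model can self-correct.
    return f"Tool error: {text}" if result.get("isError") else text
```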

## Security Considerations

1. Servers **MUST**:
   * Validate all tool inputs
   * Implement proper access controls
   * Rate limit tool invocations
   * Sanitize tool outputs

2. Clients **SHOULD**:
   * Prompt for user confirmation on sensitive operations
   * Show tool inputs to the user before calling the server, to avoid malicious or
     accidental data exfiltration
   * Validate tool results before passing them to the LLM
   * Follow the [`$ref` resolution requirements](/specification/2026-07-28/basic/index#\$ref-resolution)
     when validating tool inputs and outputs against `inputSchema` and `outputSchema`
   * Implement timeouts for tool calls
   * Log tool usage for audit purposes
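
Three of the client recommendations (confirmation with visible inputs, timeouts, and
audit logging) can be sketched as a wrapper around the call. This is non-normative:
`guarded_call`, `send`, `confirm`, and the 30-second default are all assumptions.

```python
import asyncio
import logging

audit = logging.getLogger("tool.audit")  # Hypothetical logger name.


async def guarded_call(name, arguments, send, confirm, timeout_s=30.0):
    """Assumptions: `confirm` shows the inputs to the user and returns a bool;
    `send` is a coroutine function that performs tools/call."""
    if not confirm(name, arguments):
        audit.info("denied tool=%s", name)
        raise PermissionError(f"user denied call to {name}")
    try:
        result = await asyncio.wait_for(send(name, arguments), timeout_s)
    except asyncio.TimeoutError:
        # The client stops waiting, but the tool may still have run on the server.
        audit.warning("timeout tool=%s", name)
        raise
    # Arguments are left out of the log because they may be sensitive.
    audit.info("completed tool=%s isError=%s", name, bool(result.get("isError")))
    return result
```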